---
title: Audit Claude Tag settings
url: https://platform.claude.com/docs/en/manage-claude/claude-tag-api/audit
description: See which settings apply in each channel, where each comes from, and where Bundles are attached.
featureMetadata:
  status: beta
  betaHeader: experimental-claude-tag-2026-10-21
---

> **Beta:** The Claude Tag API is available to Claude Enterprise organizations only.

A channel’s settings can come from the channel, its workspace, or your Slack defaults (the organization-wide values set in claude.ai). The [Claude Tag API](https://platform.claude.com/docs/en/manage-claude/claude-tag-api) combines those levels and names where each value comes from, so you can check that Claude follows your policy. It also shows where each [Claude Tag Bundle](https://platform.claude.com/docs/en/manage-claude/claude-tag-api/bundles), a named set of access such as connectors and repositories, is attached.

## When to audit Claude Tag settings

Audit Claude Tag settings when you:

* Can’t tell why Claude behaves as it does in one channel
* Need to know where access to a sensitive system is attached
* Must report how Claude is configured in every channel

To check channels against configuration that you keep, [sync settings from version control](https://platform.claude.com/docs/en/manage-claude/claude-tag-api/settings#sync). To find out who changed a setting, use [Claude Tag Activity Feed events](https://platform.claude.com/docs/en/manage-claude/claude-tag-api/activity-feed-events).

## Read what applies in a channel

To get the settings that apply in a channel, read the channel with `include_inherited` (Java, PHP: `includeInherited`; C#, Go: `IncludeInherited`) set to `true`.

The samples need the Enterprise Admin API key from the [Claude Tag API prerequisites](https://platform.claude.com/docs/en/manage-claude/claude-tag-api#prerequisites) in `ANTHROPIC_API_KEY`. An audit needs only the `read:claude_tag` scope.

Get the channel’s `slch_` ID from a [lookup by Slack ID](https://platform.claude.com/docs/en/manage-claude/claude-tag-api/channel-rules#lookups). In an Enterprise Grid, also try the lookup with the Grid’s ID. If no lookup finds the channel, [read the workspace](https://platform.claude.com/docs/en/manage-claude/claude-tag-api/channel-rules#workspace-object) with inherited values instead. This request reads a channel:

<CodeGroup>
  ```bash cURL
  curl "https://api.anthropic.com/v1/organizations/claude_tag/slack_channels/slch_011CZkZmRt4vNq8sHbYw2KdX?include_inherited=true" \
    -H "x-api-key: $ANTHROPIC_API_KEY" \
    -H "anthropic-version: 2026-10-21" \
    -H "anthropic-beta: experimental-claude-tag-2026-10-21"
  ```

  ```bash CLI
  ant beta:organization:claude-tag:slack-channels retrieve \
    --id slch_011CZkZmRt4vNq8sHbYw2KdX \
    --include-inherited
  ```

  ```python Python
  import anthropic

  client = anthropic.Anthropic()

  channel = client.beta.organization.claude_tag.slack_channels.retrieve(
      "slch_011CZkZmRt4vNq8sHbYw2KdX",
      include_inherited=True,
  )

  print(channel.settings.instructions)
  ```

  ```typescript TypeScript
  import Anthropic from "@anthropic-ai/sdk";

  const client = new Anthropic();

  const channel = await client.beta.organization.claudeTag.slackChannels.retrieve(
    "slch_011CZkZmRt4vNq8sHbYw2KdX",
    { include_inherited: true }
  );

  console.log(channel.settings.instructions);
  ```

  ```csharp C#
  using Anthropic;

  AnthropicClient client = new();

  var channel = await client.Beta.Organization.ClaudeTag.SlackChannels.Retrieve(
      "slch_011CZkZmRt4vNq8sHbYw2KdX",
      new() { IncludeInherited = true }
  );

  Console.WriteLine(channel.Settings.Instructions);
  ```

  ```go Go
  package main

  import (
  	"context"
  	"fmt"
  	"log"

  	"github.com/anthropics/anthropic-sdk-go/v2"
  )

  func main() {
  	client := anthropic.NewClient()

  	channel, err := client.Beta.Organization.ClaudeTag.SlackChannels.Get(
  		context.Background(),
  		"slch_011CZkZmRt4vNq8sHbYw2KdX",
  		anthropic.BetaOrganizationClaudeTagSlackChannelGetParams{
  			IncludeInherited: anthropic.Bool(true),
  		},
  	)
  	if err != nil {
  		log.Fatal(err)
  	}

  	fmt.Println(channel.Settings.Instructions)
  }
  ```

  ```java Java
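  import com.anthropic.client.AnthropicClient;
  import com.anthropic.client.okhttp.AnthropicOkHttpClient;
  import com.anthropic.models.beta.organization.claudetag.slackchannels.SlackChannelRetrieveParams;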

  void main() {
      AnthropicClient client = AnthropicOkHttpClient.fromEnv();

      var params = SlackChannelRetrieveParams.builder()
          .includeInherited(true)
          .build();
      var channel = client.beta().organization().claudeTag().slackChannels()
          .retrieve("slch_011CZkZmRt4vNq8sHbYw2KdX", params);

      IO.println(channel.settings().instructions().orElse(null));
  }
  ```

  ```php PHP
  <?php

  require_once __DIR__ . '/vendor/autoload.php';

  use Anthropic\Client;

  $client = new Client();

  $channel = $client->beta->organization->claudeTag->slackChannels->retrieve(
      id: 'slch_011CZkZmRt4vNq8sHbYw2KdX',
      includeInherited: true,
  );

  echo "{$channel->settings->instructions}\n";
  ```

  ```ruby Ruby
  require "anthropic"

  client = Anthropic::Client.new

  channel_id = "slch_011CZkZmRt4vNq8sHbYw2KdX"
  channel = client.beta.organization.claude_tag.slack_channels.retrieve(channel_id, include_inherited: true)

  puts channel.settings.instructions
  ```

  ```rust Rust
  // cargo add anthropic --features admin
  let client = Client::from_env()?;

  let params =
      SlackChannelRetrieveParams::new("slch_011CZkZmRt4vNq8sHbYw2KdX").include_inherited(true);
  let channel = client
      .beta()
      .organization()
      .claude_tag()
      .slack_channels()
      .retrieve(params)
      .await?;

  println!(
      "{}",
      channel.settings.instructions.as_deref().unwrap_or("none")
  );
  ```
</CodeGroup>

In this response, the Slack defaults set instructions, the workspace turns Claude off, and the channel sets a model:

```json Response
{
  "type": "slack_channel",
  "id": "slch_011CZkZmRt4vNq8sHbYw2KdX",
  "slack": {
    "workspace_id": "T01ABCD2EFG",
    "channel_id": "C05HJKL6MNP"
  },
  "settings": {
    "enabled": false,
    "instructions": "Be brief.",
    "model": "claude-opus-5-6",
    "environment_id": null,
    "guest_policy": { "type": "restrict" },
    "reply_mode": null
  },
  "sources": {
    "enabled": {
      "type": "slack_workspace",
      "slack_workspace_id": "slws_011CZkZnWa7xPc3uJfZe5LgT"
    },
    "instructions": [{ "type": "slack_default" }],
    "model": {
      "type": "slack_channel",
      "slack_channel_id": "slch_011CZkZmRt4vNq8sHbYw2KdX"
    },
    "environment_id": { "type": "default" },
    "guest_policy": { "type": "default" },
    "reply_mode": { "type": "default" }
  },
  "created_at": "2026-10-19T16:20:05Z",
  "updated_at": "2026-10-19T16:24:38Z"
}
```

To tell a channel’s own value from an inherited one, check the setting’s [source type](https://platform.claude.com/docs/en/manage-claude/claude-tag-api/setting-values#source-types) in `sources`. The type `slack_default` means the value comes from your Slack defaults. The type `default` means no level sets a value, so the built-in value applies. Instructions join the text from every level, so their source is a list.
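
This minimal sketch shows one way to separate inherited values from the channel’s own, assuming you parsed the response JSON into a Python dictionary. The helpers `source_types` and `inherited_settings` are hypothetical, not part of the SDK, and the sample data is a subset of the response’s `sources`:

```python
def source_types(source) -> list[str]:
    """Hypothetical helper: return the source types in one `sources` entry."""
    # `instructions` has a list of sources. The other settings have one object.
    entries = source if isinstance(source, list) else [source]
    return [entry["type"] for entry in entries]


def inherited_settings(channel: dict) -> dict[str, list[str]]:
    """Hypothetical helper: map each setting the channel doesn't set to its sources."""
    inherited = {}
    for name, source in channel["sources"].items():
        types = source_types(source)
        # Skip any setting that the channel itself sets or contributes to.
        if "slack_channel" not in types:
            inherited[name] = types
    return inherited


channel = {
    "sources": {
        "enabled": {
            "type": "slack_workspace",
            "slack_workspace_id": "slws_011CZkZnWa7xPc3uJfZe5LgT",
        },
        "instructions": [{"type": "slack_default"}],
        "model": {
            "type": "slack_channel",
            "slack_channel_id": "slch_011CZkZmRt4vNq8sHbYw2KdX",
        },
        "guest_policy": {"type": "default"},
    }
}

for name, types in inherited_settings(channel).items():
    print(f"{name}: {', '.join(types)}")
# enabled: slack_workspace
# instructions: slack_default
# guest_policy: default
```

The sketch counts instructions as the channel’s own when the channel contributes any text, even if other levels contribute too.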

No endpoint lists the Bundles attached to one channel or workspace, so also [see where each Bundle is attached](https://platform.claude.com/docs/en/manage-claude/claude-tag-api/audit#bundle-attachments).

## See where a Bundle is attached

A Bundle’s targets are its attachments to channels and workspaces. To list them, send the Bundle’s ID, which you get when you [find a Bundle](https://platform.claude.com/docs/en/manage-claude/claude-tag-api/bundles#list-bundles):

<CodeGroup>
  ```bash cURL
  curl "https://api.anthropic.com/v1/organizations/claude_tag/bundles/capp_011CZkZjLP1cWxj5EtMmdgbq/targets" \
    -H "x-api-key: $ANTHROPIC_API_KEY" \
    -H "anthropic-version: 2026-10-21" \
    -H "anthropic-beta: experimental-claude-tag-2026-10-21"
  ```

  ```bash CLI
  ant beta:organization:claude-tag:bundles:targets list \
    --bundle-id capp_011CZkZjLP1cWxj5EtMmdgbq
  ```

  ```python Python
  import anthropic

  client = anthropic.Anthropic()

  targets = client.beta.organization.claude_tag.bundles.targets.list(
      "capp_011CZkZjLP1cWxj5EtMmdgbq"
  )

  # Automatically fetches more pages as needed.
  for target in targets:
      print(f"{target.id}: {target.type}")
  ```

  ```typescript TypeScript
  import Anthropic from "@anthropic-ai/sdk";

  const client = new Anthropic();

  const targets = await client.beta.organization.claudeTag.bundles.targets.list(
    "capp_011CZkZjLP1cWxj5EtMmdgbq"
  );

  for await (const target of targets) {
    console.log(`${target.id}: ${target.type}`);
  }
  ```

  ```csharp C#
  using Anthropic;

  AnthropicClient client = new();

  var page = await client.Beta.Organization.ClaudeTag.Bundles.Targets.List(
      "capp_011CZkZjLP1cWxj5EtMmdgbq"
  );

  await foreach (var target in page.Paginate())
  {
      Console.WriteLine($"{target.ID}: {target.Type.Raw()}");
  }
  ```

  ```go Go
  package main

  import (
  	"context"
  	"fmt"
  	"log"

  	"github.com/anthropics/anthropic-sdk-go/v2"
  )

  func main() {
  	client := anthropic.NewClient()

  	targets := client.Beta.Organization.ClaudeTag.Bundles.Targets.ListAutoPaging(
  		context.Background(),
  		"capp_011CZkZjLP1cWxj5EtMmdgbq",
  		anthropic.BetaOrganizationClaudeTagBundleTargetListParams{},
  	)

  	// Automatically fetches more pages as needed.
  	for targets.Next() {
  		target := targets.Current()
  		fmt.Printf("%s: %s\n", target.ID, target.Type)
  	}
  	if err := targets.Err(); err != nil {
  		log.Fatal(err)
  	}
  }
  ```

  ```java Java
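  import com.anthropic.client.AnthropicClient;
  import com.anthropic.client.okhttp.AnthropicOkHttpClient;

  void main() {
      AnthropicClient client = AnthropicOkHttpClient.fromEnv();

      var targets = client.beta().organization().claudeTag().bundles().targets()
          .list("capp_011CZkZjLP1cWxj5EtMmdgbq");

      // Automatically fetches more pages as needed.
      for (var target : targets.autoPager()) {
          IO.println(target.id() + ": " + target.type().asString());
      }
  }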
  ```

  ```php PHP
  <?php

  require_once __DIR__ . '/vendor/autoload.php';

  use Anthropic\Client;

  $client = new Client();

  $targets = $client->beta->organization->claudeTag->bundles->targets->list(
      bundleID: 'capp_011CZkZjLP1cWxj5EtMmdgbq',
  );

  // Automatically fetches more pages as needed.
  foreach ($targets->pagingEachItem() as $target) {
      echo "{$target->id}: {$target->type}\n";
  }
  ```

  ```ruby Ruby
  require "anthropic"

  client = Anthropic::Client.new

  bundle_id = "capp_011CZkZjLP1cWxj5EtMmdgbq"
  page = client.beta.organization.claude_tag.bundles.targets.list(bundle_id)

  page.auto_paging_each do |target|
    puts "#{target.id}: #{target.type}"
  end
  ```

  ```rust Rust
  let client = Client::from_env()?;

  let mut targets = client
      .beta()
      .organization()
      .claude_tag()
      .bundles()
      .targets()
      .list("capp_011CZkZjLP1cWxj5EtMmdgbq")
      .auto_pager();

  // Automatically fetches more pages as needed.
  while let Some(target) = targets.try_next().await? {
      println!("{}: {}", target.id().unwrap_or("none"), target.kind());
  }
  ```
</CodeGroup>

In this response, the Bundle is attached to one channel and one workspace. A workspace target also covers the workspace’s channels:

```json Response
{
  "data": [
    {
      "type": "slack_channel",
      "id": "btgt_011CZkZpBv9yQd6wKhAr8MnU1CZkZwPd5fSj8tMxUr3ZcH",
      "slack_channel_id": "slch_011CZkZmRt4vNq8sHbYw2KdX",
      "created_at": "2026-10-19T16:21:44Z"
    },
    {
      "type": "slack_workspace",
      "id": "btgt_011CZkZuMc3dVk7xQpGw9StZ1CZkZxRe6gTk9uNyVs4adJ",
      "slack_workspace_id": "slws_011CZkZnWa7xPc3uJfZe5LgT",
      "created_at": "2026-09-12T08:17:02Z"
    }
  ],
  "next_page": null
}
```
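
A workspace target carries an `slws_` ID, but a channel names its workspace by Slack’s own ID, so finding the covered channels takes one extra lookup. This sketch shows that join on parsed JSON. It assumes each workspace object has its `slws_` ID in `id` and Slack’s ID in `slack.workspace_id`. The helper `covered_channels` and the `example` IDs are hypothetical:

```python
def covered_channels(
    targets: list[dict], workspaces: list[dict], channels: list[dict]
) -> set[str]:
    """Hypothetical helper: return the slch_ IDs that a Bundle's targets cover."""
    # Assumption: a workspace object has `id` (slws_) and `slack.workspace_id`.
    slack_id_by_slws = {w["id"]: w["slack"]["workspace_id"] for w in workspaces}

    covered = set()
    for target in targets:
        if target["type"] == "slack_channel":
            covered.add(target["slack_channel_id"])
        elif target["type"] == "slack_workspace":
            slack_id = slack_id_by_slws.get(target["slack_workspace_id"])
            # A workspace target covers each listed channel in that workspace.
            covered.update(
                c["id"] for c in channels if c["slack"]["workspace_id"] == slack_id
            )
    return covered


targets = [
    {"type": "slack_channel", "slack_channel_id": "slch_example_a"},
    {"type": "slack_workspace", "slack_workspace_id": "slws_example_1"},
]
workspaces = [{"id": "slws_example_1", "slack": {"workspace_id": "T_EXAMPLE_1"}}]
channels = [
    {"id": "slch_example_a", "slack": {"workspace_id": "T_EXAMPLE_2"}},
    {"id": "slch_example_b", "slack": {"workspace_id": "T_EXAMPLE_1"}},
    {"id": "slch_example_c", "slack": {"workspace_id": "T_EXAMPLE_2"}},
]

print(sorted(covered_channels(targets, workspaces, channels)))
# ['slch_example_a', 'slch_example_b']
```

The sketch expands a workspace target only to the channels that you pass in, and it doesn’t model channels shared across Grid workspaces.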

The [target list is paginated](https://platform.claude.com/docs/en/manage-claude/claude-tag-api/rules-and-limits#pagination), so read every page. Targets don’t show [all of Claude’s access](https://platform.claude.com/docs/en/manage-claude/claude-tag-api/audit#considerations).
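
The SDK samples fetch more pages for you. If you call the API directly, a loop like this sketch can read every page. It assumes that `next_page` holds a token you send with the next request and is `null` on the last page, so confirm the request parameter in the pagination rules. The `iter_items` helper, the `fetch_page` callable, and the sample pages are hypothetical:

```python
from collections.abc import Callable, Iterator
from typing import Optional


def iter_items(fetch_page: Callable[[Optional[str]], dict]) -> Iterator[dict]:
    """Hypothetical helper: yield every item from every page of a list."""
    token = None  # The first request sends no page token.
    while True:
        page = fetch_page(token)
        yield from page["data"]
        # Assumption: `next_page` is a token, and null (None) marks the last page.
        token = page["next_page"]
        if token is None:
            return


# Hypothetical pages that stand in for HTTP responses, keyed by page token.
pages = {
    None: {"data": [{"id": "btgt_example_a"}], "next_page": "token_2"},
    "token_2": {"data": [{"id": "btgt_example_b"}], "next_page": None},
}

target_ids = [item["id"] for item in iter_items(lambda token: pages[token])]
print(target_ids)
# ['btgt_example_a', 'btgt_example_b']
```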

## Audit every channel

To check your organization against your policy, follow these steps and read [every page of each list](https://platform.claude.com/docs/en/manage-claude/claude-tag-api/rules-and-limits#pagination):

1. Call [List Slack Workspaces](https://platform.claude.com/docs/en/api/beta/organization/claude_tag/slack_workspaces/list) with `include_inherited` (Java, PHP: `includeInherited`; C#, Go: `IncludeInherited`) set to `true`.
2. For each workspace, call [List Slack Channels](https://platform.claude.com/docs/en/api/beta/organization/claude_tag/slack_channels/list) with the same parameter. Send Slack’s own ID for the workspace, from its `slack.workspace_id` (Java: `slack.workspaceId`; PHP: `slack.workspaceID`; C#, Go: `Slack.WorkspaceID`), not its `slws_` ID.
3. If your organization connected a Slack Enterprise Grid, also list the [channels stored under the Grid’s ID](https://platform.claude.com/docs/en/manage-claude/claude-tag-api/channel-rules#grid-channels).
4. Call [List Bundles](https://platform.claude.com/docs/en/api/beta/organization/claude_tag/bundles/list) and list each Bundle’s targets.
5. Match each target’s `slch_` ID to a channel, or its `slws_` ID to a workspace and that workspace’s channels.
6. Check claude.ai for [access and channels that the lists leave out](https://platform.claude.com/docs/en/manage-claude/claude-tag-api/audit#considerations).
7. Flag the settings and access that your policy forbids. For example, flag an unapproved channel where Claude is on, or a channel whose [guest policy](https://platform.claude.com/docs/en/manage-claude/claude-tag-api/setting-values#guest-policy) is `allow`.
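
The two example checks in the last step can be sketched as follows, assuming `channels` holds parsed channel objects that you listed with inherited values. The `find_violations` helper, the approved set, and the `example` IDs are hypothetical, so replace them with your own policy:

```python
def find_violations(channels: list[dict], approved: set[str]) -> list[tuple[str, str]]:
    """Hypothetical helper: return (channel ID, reason) for each policy violation."""
    violations = []
    for channel in channels:
        settings = channel["settings"]
        if settings["enabled"] and channel["id"] not in approved:
            violations.append((channel["id"], "Claude is on in an unapproved channel"))
        if settings["guest_policy"]["type"] == "allow":
            violations.append((channel["id"], "guest policy is allow"))
    return violations


# Hypothetical policy and channels, trimmed to the fields that the checks read.
approved = {"slch_example_a"}
channels = [
    {
        "id": "slch_example_a",
        "settings": {"enabled": True, "guest_policy": {"type": "allow"}},
    },
    {
        "id": "slch_example_b",
        "settings": {"enabled": True, "guest_policy": {"type": "restrict"}},
    },
    {
        "id": "slch_example_c",
        "settings": {"enabled": False, "guest_policy": {"type": "restrict"}},
    },
]

for channel_id, reason in find_violations(channels, approved):
    print(f"{channel_id}: {reason}")
# slch_example_a: guest policy is allow
# slch_example_b: Claude is on in an unapproved channel
```

To find the level where you can fix a flagged value, read that setting’s entry in the channel’s `sources`.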

If any request fails, find the fix in [Claude Tag API troubleshooting](https://platform.claude.com/docs/en/manage-claude/claude-tag-api/troubleshooting).

## Considerations

An audit through the Claude Tag API has these gaps:

* **Targets show only channels and workspaces:** Check claude.ai for Bundles attached to anything else, such as your Slack defaults or a [rule that covers many channels](https://claude.com/docs/claude-tag/admins/attach-to-scope#attach-a-bundle-to-channels-by-name).
* **Some Bundles aren’t listed:** The API leaves out [Bundles that Claude Tag manages](https://platform.claude.com/docs/en/manage-claude/claude-tag-api/bundle-rules-and-limits#claude-tag-managed), such as one that it creates for a channel.
* **Some channels aren’t listed:** Lists hold only [channels that are set up](https://platform.claude.com/docs/en/manage-claude/claude-tag-api/channel-rules#set-up-and-ownership). Any other channel stores no settings, so it follows its workspace.
* **Some Grid workspaces aren’t listed:** Check claude.ai for any that [aren’t set up](https://platform.claude.com/docs/en/manage-claude/claude-tag-api/channel-rules#grid-workspaces-not-set-up).
* **Shared channels can differ:** In a [channel shared across Grid workspaces](https://claude.com/docs/claude-tag/admins/restrict-access#channels-shared-across-workspaces-in-your-enterprise-grid), Claude might use only your Slack defaults, whatever the API returns. Claude can also be on because it’s turned on for [the same channel under another workspace](https://platform.claude.com/docs/en/manage-claude/claude-tag-api/setting-values#grid-inheritance). Sharing a channel with another workspace also [changes which Bundles apply there](https://claude.com/docs/claude-tag/admins/attach-to-scope#attach-to-a-channel).
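
An audit report can handle unlisted channels and workspaces with a fallback. This sketch looks for the channel under its workspace, then under the Grid’s ID, then falls back to the workspace, and marks anything left for a manual check. It assumes that workspace objects have a `settings` field like channels do. The `settings_for` helper, the lookup tables, and the `EXAMPLE` IDs are hypothetical:

```python
from typing import Optional


def settings_for(
    workspace_id: str,
    channel_id: str,
    channels: dict,
    workspaces: dict,
    grid_id: Optional[str] = None,
) -> tuple[str, Optional[dict]]:
    """Hypothetical helper: return (where the settings came from, settings)."""
    # `channels` is keyed by (Slack ID the channel was listed under, channel ID).
    for owner_id in (workspace_id, grid_id):
        channel = channels.get((owner_id, channel_id))
        if channel is not None:
            return "channel", channel["settings"]
    # A channel that isn't set up stores no settings, so it follows its workspace.
    # Assumption: workspace objects have a `settings` field.
    workspace = workspaces.get(workspace_id)
    if workspace is not None:
        return "workspace", workspace["settings"]
    return "check claude.ai", None


channels = {("E_EXAMPLE", "C_GRID"): {"settings": {"enabled": True}}}
workspaces = {"T_EXAMPLE": {"settings": {"enabled": False}}}

print(settings_for("T_EXAMPLE", "C_GRID", channels, workspaces, "E_EXAMPLE"))
# ('channel', {'enabled': True})
print(settings_for("T_EXAMPLE", "C_OTHER", channels, workspaces, "E_EXAMPLE"))
# ('workspace', {'enabled': False})
print(settings_for("T_MISSING", "C_OTHER", channels, workspaces))
# ('check claude.ai', None)
```

The sketch reports only what the API returns, so check channels shared across Grid workspaces separately.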

## Reference

<CardGroup cols={2}>
  <Card title="Claude Tag endpoints" icon="code-brackets" href="https://platform.claude.com/docs/en/api/beta/organization/claude_tag">
    Look up each endpoint’s parameters and responses
  </Card>

  <Card title="Claude Tag setting values and inheritance" icon="sliders" href="https://platform.claude.com/docs/en/manage-claude/claude-tag-api/setting-values">
    Look up each setting’s values, limits, and inheritance rule
  </Card>

  <Card title="Claude Tag channel and workspace rules" icon="book" href="https://platform.claude.com/docs/en/manage-claude/claude-tag-api/channel-rules">
    Look up setup, removal, and Enterprise Grid rules
  </Card>

  <Card title="Claude Tag API rules and limits" icon="list" href="https://platform.claude.com/docs/en/manage-claude/claude-tag-api/rules-and-limits">
    Look up scopes, IDs, pagination, and rate limits
  </Card>
</CardGroup>