---
title: Change Claude Tag settings
url: https://platform.claude.com/docs/en/manage-claude/claude-tag-api/settings
description: Change or clear Claude Tag settings on Slack channels and workspaces, turn Claude on only in approved channels, and sync settings from version control.
featureMetadata:
  status: beta
  betaHeader: experimental-claude-tag-2026-10-21
---

> **Beta:** The Claude Tag API is available to Claude Enterprise organizations only.

Claude Tag settings control whether Claude is on in Slack and how it behaves, including its instructions and model. Change them with the [Claude Tag API](https://platform.claude.com/docs/en/manage-claude/claude-tag-api) to fit Claude to each team without editing every channel by hand in claude.ai.

## When to adjust Claude Tag settings

Adjust Claude Tag settings when you:

* Need Claude on or off in one channel
* Want the same behavior across a workspace’s channels
* Must approve each channel before Claude answers there
* Keep your Slack configuration in a repository

By default, a channel [inherits its settings](https://platform.claude.com/docs/en/manage-claude/claude-tag-api/setting-values#inheritance) from its workspace and from your organization’s Slack defaults, which an organization owner sets in claude.ai. Leave a setting unset on the channel when it should follow those inherited values.
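
To predict which value a channel follows, you can model the lookup locally. This is a minimal sketch, assuming the most specific stored value wins: channel, then workspace, then organization default. The `effective_value` helper and its dictionary inputs are hypothetical, and it doesn’t cover instructions, which combine instead of overriding. Check each setting’s own inheritance rule before you rely on it.

```python
def effective_value(name, channel, workspace, organization):
    """Hypothetical helper: return the most specific stored value of a setting."""
    # Assumption: each argument is a dict of the settings stored at that level,
    # and a missing key or None means "inherit from the next level".
    for stored in (channel, workspace, organization):
        value = stored.get(name)
        if value is not None:  # False is a stored value, so don't test truthiness
            return value
    return None


organization = {"enabled": True}
workspace = {"enabled": False}

print(effective_value("enabled", {}, workspace, organization))  # False
print(effective_value("enabled", {"enabled": True}, workspace, organization))  # True
```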

If you already use Terraform, [manage Claude Tag with Terraform](https://platform.claude.com/docs/en/manage-claude/claude-tag-api/terraform) instead.

## Change a channel’s settings

Find the channel’s `slch_` ID, then send only the settings to change. The samples expect the Enterprise Admin API key from the [Claude Tag API prerequisites](https://platform.claude.com/docs/en/manage-claude/claude-tag-api#prerequisites) in the `ANTHROPIC_API_KEY` environment variable.

<Steps>
  <Step title="Find the channel">
    List channels, filtered by Slack’s own IDs for the workspace and the channel:

    <CodeGroup>
      ```bash cURL
      curl "https://api.anthropic.com/v1/organizations/claude_tag/slack_channels?slack_workspace_id=T01ABCD2EFG&slack_channel_id=C05HJKL6MNP" \
        -H "x-api-key: $ANTHROPIC_API_KEY" \
        -H "anthropic-version: 2026-10-21" \
        -H "anthropic-beta: experimental-claude-tag-2026-10-21"
      ```

      ```bash CLI
      ant beta:organization:claude-tag:slack-channels list \
        --slack-workspace-id T01ABCD2EFG \
        --slack-channel-id C05HJKL6MNP
      ```

      ```python Python
      import anthropic

      client = anthropic.Anthropic()

      page = client.beta.organization.claude_tag.slack_channels.list(
          slack_workspace_id="T01ABCD2EFG",
          slack_channel_id="C05HJKL6MNP",
      )

      for channel in page.data:
          print(channel.id)
      ```

      ```typescript TypeScript
      import Anthropic from "@anthropic-ai/sdk";

      const client = new Anthropic();

      const page = await client.beta.organization.claudeTag.slackChannels.list({
        slack_workspace_id: "T01ABCD2EFG",
        slack_channel_id: "C05HJKL6MNP"
      });

      for (const channel of page.data) {
        console.log(channel.id);
      }
      ```

      ```csharp C#
      using Anthropic;

      AnthropicClient client = new();

      var page = await client.Beta.Organization.ClaudeTag.SlackChannels.List(
          new() { SlackWorkspaceID = "T01ABCD2EFG", SlackChannelID = "C05HJKL6MNP" }
      );

      foreach (var channel in page.Items)
      {
          Console.WriteLine(channel.ID);
      }
      ```

      ```go Go
      package main

      import (
      	"context"
      	"fmt"
      	"log"

      	"github.com/anthropics/anthropic-sdk-go/v2"
      )

      func main() {
      	client := anthropic.NewClient()

      	page, err := client.Beta.Organization.ClaudeTag.SlackChannels.List(
      		context.Background(),
      		anthropic.BetaOrganizationClaudeTagSlackChannelListParams{
      			SlackWorkspaceID: "T01ABCD2EFG",
      			SlackChannelID:   anthropic.String("C05HJKL6MNP"),
      		},
      	)
      	if err != nil {
      		log.Fatal(err)
      	}

      	for _, channel := range page.Data {
      		fmt.Println(channel.ID)
      	}
      }
      ```

      ```java Java
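      import com.anthropic.client.AnthropicClient;
      import com.anthropic.client.okhttp.AnthropicOkHttpClient;
      import com.anthropic.models.beta.organization.claudetag.slackchannels.SlackChannelListParams;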

      void main() {
          AnthropicClient client = AnthropicOkHttpClient.fromEnv();

          var params = SlackChannelListParams.builder()
              .slackWorkspaceId("T01ABCD2EFG")
              .slackChannelId("C05HJKL6MNP")
              .build();
          var page = client.beta().organization().claudeTag().slackChannels().list(params);

          for (var channel : page.items()) {
              IO.println(channel.id());
          }
      }
      ```

      ```php PHP
      use Anthropic\Client;

      $client = new Client();

      $channels = $client->beta->organization->claudeTag->slackChannels->list(
          slackWorkspaceID: 'T01ABCD2EFG',
          slackChannelID: 'C05HJKL6MNP',
      );

      foreach ($channels->getItems() as $channel) {
          echo "{$channel->id}\n";
      }
      ```

      ```ruby Ruby
      require "anthropic"

      client = Anthropic::Client.new

      page = client.beta.organization.claude_tag.slack_channels.list(
        slack_workspace_id: "T01ABCD2EFG",
        slack_channel_id: "C05HJKL6MNP"
      )

      page.data&.each do |channel|
        puts channel.id
      end
      ```

      ```rust Rust
      // cargo add anthropic --features admin
      let client = Client::from_env()?;

      let params = SlackChannelListParams::new("T01ABCD2EFG").slack_channel_id("C05HJKL6MNP");
      let page = client
          .beta()
          .organization()
          .claude_tag()
          .slack_channels()
          .list(params)
          .await?;

      for channel in page {
          println!("{}", channel.id);
      }
      ```
    </CodeGroup>

    Store the returned channel’s ID, which starts with `slch_`.

    If the list is empty, [set up the channel](https://platform.claude.com/docs/en/manage-claude/claude-tag-api#basic-usage) to give it an ID. In a Slack Enterprise Grid, first look for the channel [under the Grid’s ID](https://platform.claude.com/docs/en/manage-claude/claude-tag-api/channel-rules#grid-channels). For a `404`, see [Lookups by Slack ID](https://platform.claude.com/docs/en/manage-claude/claude-tag-api/channel-rules#lookups).
  </Step>

  <Step title="Update the channel">
    <Warning>
      Changing a channel’s [guest policy](https://platform.claude.com/docs/en/manage-claude/claude-tag-api/setting-values#guest-policy), which sets what Claude does while a Slack guest is present, can end Claude’s [running sessions](https://claude.com/docs/claude-tag/concepts/glossary#session) there.
    </Warning>

    Send the `slch_` ID and the settings to change. This request sets `enabled` (`Enabled` in C# and Go) to `false`, which turns Claude off, and leaves the other settings as they are:

    <CodeGroup>
      ```bash cURL
      curl -X POST "https://api.anthropic.com/v1/organizations/claude_tag/slack_channels/slch_011CZkZmRt4vNq8sHbYw2KdX" \
        -H "content-type: application/json" \
        -H "x-api-key: $ANTHROPIC_API_KEY" \
        -H "anthropic-version: 2026-10-21" \
        -H "anthropic-beta: experimental-claude-tag-2026-10-21" \
        -d '{"settings": {"enabled": false}}'
      ```

      ```bash CLI
      ant beta:organization:claude-tag:slack-channels update \
        --id slch_011CZkZmRt4vNq8sHbYw2KdX \
        --settings '{enabled: false}'
      ```

      ```python Python
      import anthropic

      client = anthropic.Anthropic()

      channel = client.beta.organization.claude_tag.slack_channels.update(
          "slch_011CZkZmRt4vNq8sHbYw2KdX",
          settings={"enabled": False},
      )

      print(channel.settings.enabled)
      ```

      ```typescript TypeScript
      import Anthropic from "@anthropic-ai/sdk";

      const client = new Anthropic();

      const channel = await client.beta.organization.claudeTag.slackChannels.update(
        "slch_011CZkZmRt4vNq8sHbYw2KdX",
        { settings: { enabled: false } }
      );

      console.log(channel.settings.enabled);
      ```

      ```csharp C#
      using Anthropic;

      AnthropicClient client = new();

      var channel = await client.Beta.Organization.ClaudeTag.SlackChannels.Update(
          "slch_011CZkZmRt4vNq8sHbYw2KdX",
          new() { Settings = new() { Enabled = false } }
      );

      Console.WriteLine(channel.Settings.Enabled);
      ```

      ```go Go
      package main

      import (
      	"context"
      	"fmt"
      	"log"

      	"github.com/anthropics/anthropic-sdk-go/v2"
      )

      func main() {
      	client := anthropic.NewClient()

      	channel, err := client.Beta.Organization.ClaudeTag.SlackChannels.Update(
      		context.Background(),
      		"slch_011CZkZmRt4vNq8sHbYw2KdX",
      		anthropic.BetaOrganizationClaudeTagSlackChannelUpdateParams{
      			Settings: anthropic.BetaClaudeTagSettingsUpdateParam{
      				Enabled: anthropic.Bool(false),
      			},
      		},
      	)
      	if err != nil {
      		log.Fatal(err)
      	}

      	fmt.Println(channel.Settings.Enabled)
      }
      ```

      ```java Java
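      import com.anthropic.client.AnthropicClient;
      import com.anthropic.client.okhttp.AnthropicOkHttpClient;
      import com.anthropic.models.beta.organization.claudetag.BetaClaudeTagSettingsUpdate;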
      import com.anthropic.models.beta.organization.claudetag.slackchannels.SlackChannelUpdateParams;

      void main() {
          AnthropicClient client = AnthropicOkHttpClient.fromEnv();

          var params = SlackChannelUpdateParams.builder()
              .settings(BetaClaudeTagSettingsUpdate.builder()
                  .enabled(false)
                  .build())
              .build();
          var channel = client.beta().organization().claudeTag().slackChannels()
              .update("slch_011CZkZmRt4vNq8sHbYw2KdX", params);

          IO.println(channel.settings().enabled().orElse(null));
      }
      ```

      ```php PHP
      use Anthropic\Client;

      $client = new Client();

      $channel = $client->beta->organization->claudeTag->slackChannels->update(
          id: 'slch_011CZkZmRt4vNq8sHbYw2KdX',
          settings: ['enabled' => false],
      );

      echo json_encode($channel->settings->enabled) . "\n";
      ```

      ```ruby Ruby
      require "anthropic"

      client = Anthropic::Client.new

      channel_id = "slch_011CZkZmRt4vNq8sHbYw2KdX"
      channel = client.beta.organization.claude_tag.slack_channels.update(
        channel_id,
        settings: { enabled: false }
      )

      puts channel.settings.enabled
      ```

      ```rust Rust
      let client = Client::from_env()?;

      let params = SlackChannelUpdateParams::builder()
          .id("slch_011CZkZmRt4vNq8sHbYw2KdX")
          .settings(BetaClaudeTagSettingsUpdate::new().enabled(false))
          .build();
      let channel = client
          .beta()
          .organization()
          .claude_tag()
          .slack_channels()
          .update(params)
          .await?;

      if let Some(enabled) = channel.settings.enabled {
          println!("{enabled}");
      }
      ```
    </CodeGroup>

    The response is the updated channel. It includes the settings that the channel stores, but not the ones that it inherits.
  </Step>
</Steps>

If the API rejects any setting in a channel or workspace update, it stores none of the settings in that request. Find the fix in [Claude Tag API troubleshooting](https://platform.claude.com/docs/en/manage-claude/claude-tag-api/troubleshooting).
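
In a script, you can combine the two steps above in one function. This is a minimal sketch that reuses the `list` and `update` calls from the Python samples. The `turn_off_channel` name is hypothetical, and the sketch assumes that filtering by both Slack IDs matches at most one channel.

```python
def turn_off_channel(client, slack_workspace_id, slack_channel_id):
    """Hypothetical helper: find a channel by its Slack IDs and turn Claude off in it."""
    channels = client.beta.organization.claude_tag.slack_channels

    # Step 1: look up the slch_ ID from Slack's own IDs.
    page = channels.list(
        slack_workspace_id=slack_workspace_id,
        slack_channel_id=slack_channel_id,
    )
    if not page.data:
        raise LookupError(
            f"No match for {slack_channel_id}: try the Grid's ID or set up the channel"
        )

    # Step 2: send only the setting to change.
    # Assumption: filtering by both IDs matches at most one channel.
    return channels.update(page.data[0].id, settings={"enabled": False})
```

Call it with an SDK client, for example `turn_off_channel(anthropic.Anthropic(), "T01ABCD2EFG", "C05HJKL6MNP")`.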

## Change a workspace’s settings

A setting that you change on a workspace applies in every channel that doesn’t store its own value. Instructions are the exception: a channel’s instructions add to the workspace’s instead of replacing them.
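
The following sketch contrasts the two behaviors for one workspace and one channel, and it ignores organization defaults. The `channel_view` helper and the sample instructions are hypothetical. It returns the instructions as a list that holds the text of both levels.

```python
def channel_view(workspace, channel):
    """Hypothetical model of the settings that apply in a channel."""
    # Most settings override: a value that the channel stores replaces the workspace's.
    stored = {name: value for name, value in channel.items() if value is not None}
    view = {**workspace, **stored}

    # Instructions add up: a channel adds its own to the workspace's.
    view["instructions"] = [
        level["instructions"]
        for level in (workspace, channel)
        if level.get("instructions") is not None
    ]
    return view


workspace = {"enabled": True, "instructions": "Answer briefly."}
channel = {"enabled": False, "instructions": "Link to the runbook."}

print(channel_view(workspace, channel))
# {'enabled': False, 'instructions': ['Answer briefly.', 'Link to the runbook.']}
```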

<Warning>
  Changing a workspace’s [guest policy](https://platform.claude.com/docs/en/manage-claude/claude-tag-api/setting-values#guest-policy) can end Claude’s running sessions in the channels that inherit it.
</Warning>

Send the workspace’s `slws_` ID, which [List Slack Workspaces](https://platform.claude.com/docs/en/api/beta/organization/claude_tag/slack_workspaces/list) returns. This request sets the guest policy to `restrict`, so Claude doesn’t answer while a guest is in a channel:

<CodeGroup>
  ```bash cURL
  curl -X POST "https://api.anthropic.com/v1/organizations/claude_tag/slack_workspaces/slws_011CZkZnWa7xPc3uJfZe5LgT" \
    -H "content-type: application/json" \
    -H "x-api-key: $ANTHROPIC_API_KEY" \
    -H "anthropic-version: 2026-10-21" \
    -H "anthropic-beta: experimental-claude-tag-2026-10-21" \
    -d '{"settings": {"guest_policy": {"type": "restrict"}}}'
  ```

  ```bash CLI
  ant beta:organization:claude-tag:slack-workspaces update \
    --id slws_011CZkZnWa7xPc3uJfZe5LgT \
    --settings '{guest_policy: {type: restrict}}'
  ```

  ```python Python
  import anthropic

  client = anthropic.Anthropic()

  workspace = client.beta.organization.claude_tag.slack_workspaces.update(
      "slws_011CZkZnWa7xPc3uJfZe5LgT",
      settings={"guest_policy": {"type": "restrict"}},
  )

  print(workspace.settings.guest_policy)
  ```

  ```typescript TypeScript
  import Anthropic from "@anthropic-ai/sdk";

  const client = new Anthropic();

  const workspace = await client.beta.organization.claudeTag.slackWorkspaces.update(
    "slws_011CZkZnWa7xPc3uJfZe5LgT",
    { settings: { guest_policy: { type: "restrict" } } }
  );

  console.log(workspace.settings.guest_policy?.type);
  ```

  ```csharp C#
  using Anthropic;
  using Anthropic.Models.Beta.Organization.ClaudeTag;

  AnthropicClient client = new();

  var workspace = await client.Beta.Organization.ClaudeTag.SlackWorkspaces.Update(
      "slws_011CZkZnWa7xPc3uJfZe5LgT",
      new() { Settings = new() { GuestPolicy = new BetaClaudeTagGuestPolicyRestrict() } }
  );

  Console.WriteLine(workspace.Settings.GuestPolicy?.Type.Raw());
  ```

  ```go Go
  package main

  import (
  	"context"
  	"fmt"
  	"log"

  	"github.com/anthropics/anthropic-sdk-go/v2"
  )

  func main() {
  	client := anthropic.NewClient()

  	workspace, err := client.Beta.Organization.ClaudeTag.SlackWorkspaces.Update(
  		context.Background(),
  		"slws_011CZkZnWa7xPc3uJfZe5LgT",
  		anthropic.BetaOrganizationClaudeTagSlackWorkspaceUpdateParams{
  			Settings: anthropic.BetaClaudeTagSettingsUpdateParam{
  				GuestPolicy: anthropic.BetaClaudeTagGuestPolicyUnionParam{
  					OfRestrict: &anthropic.BetaClaudeTagGuestPolicyRestrictParam{},
  				},
  			},
  		},
  	)
  	if err != nil {
  		log.Fatal(err)
  	}

  	fmt.Println(workspace.Settings.GuestPolicy.Type)
  }
  ```

  ```java Java
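  import com.anthropic.client.AnthropicClient;
  import com.anthropic.client.okhttp.AnthropicOkHttpClient;
  import com.anthropic.models.beta.organization.claudetag.BetaClaudeTagGuestPolicyRestrict;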
  import com.anthropic.models.beta.organization.claudetag.BetaClaudeTagSettingsUpdate;
  import com.anthropic.models.beta.organization.claudetag.slackworkspaces.SlackWorkspaceUpdateParams;

  void main() {
      AnthropicClient client = AnthropicOkHttpClient.fromEnv();

      var params = SlackWorkspaceUpdateParams.builder()
          .settings(BetaClaudeTagSettingsUpdate.builder()
              .guestPolicy(BetaClaudeTagGuestPolicyRestrict.builder().build())
              .build())
          .build();
      var workspace = client.beta().organization().claudeTag().slackWorkspaces()
          .update("slws_011CZkZnWa7xPc3uJfZe5LgT", params);

      IO.println(workspace.settings().guestPolicy().map(policy -> policy.type().asString()).orElse(null));
  }
  ```

  ```php PHP
  use Anthropic\Client;

  $client = new Client();

  $workspace = $client->beta->organization->claudeTag->slackWorkspaces->update(
      id: 'slws_011CZkZnWa7xPc3uJfZe5LgT',
      settings: ['guestPolicy' => ['type' => 'restrict']],
  );

  echo "{$workspace->settings->guestPolicy?->type}\n";
  ```

  ```ruby Ruby
  require "anthropic"

  client = Anthropic::Client.new

  workspace_id = "slws_011CZkZnWa7xPc3uJfZe5LgT"
  workspace = client.beta.organization.claude_tag.slack_workspaces.update(
    workspace_id,
    settings: { guest_policy: { type: :restrict } }
  )

  puts workspace.settings.guest_policy&.type
  ```

  ```rust Rust
  use anthropic::{
      Client,
      types::beta::organization::claude_tag::{
          BetaClaudeTagGuestPolicy, BetaClaudeTagSettingsUpdate,
          slack_workspaces::SlackWorkspaceUpdateParams,
      },
  };

  #[tokio::main]
  async fn main() -> anthropic::Result<()> {
      let client = Client::from_env()?;

      let settings =
          BetaClaudeTagSettingsUpdate::new().guest_policy(BetaClaudeTagGuestPolicy::restrict());
      let params = SlackWorkspaceUpdateParams::builder()
          .id("slws_011CZkZnWa7xPc3uJfZe5LgT")
          .settings(settings)
          .build();
      let workspace = client
          .beta()
          .organization()
          .claude_tag()
          .slack_workspaces()
          .update(params)
          .await?;

      if let Some(guest_policy) = &workspace.settings.guest_policy {
          println!("{guest_policy:?}");
      }
      Ok(())
  }
  ```
</CodeGroup>

## Clear a setting

To make a channel or workspace inherit a setting again, set it to `null`. A setting that you leave out keeps its value. Clearing a stored `enabled` value of `false` can turn Claude on. Clearing a guest policy of `restrict` can let Claude answer while a Slack guest is in the channel.
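
An update therefore treats each setting in one of three ways: a value replaces the stored one, `null` removes it, and an omitted setting stays as it is. This minimal sketch models that effect on a dictionary of stored settings. The `apply_update` helper is hypothetical and doesn’t model validation errors.

```python
def apply_update(stored, changes):
    """Hypothetical model of how an update affects the stored settings."""
    result = dict(stored)  # settings missing from `changes` keep their value
    for name, value in changes.items():
        if value is None:  # JSON null: drop the stored value so it's inherited again
            result.pop(name, None)
        else:
            result[name] = value
    return result


stored = {"enabled": False, "instructions": "Answer briefly."}

print(apply_update(stored, {"instructions": None}))
# {'enabled': False}
print(apply_update(stored, {"enabled": True}))
# {'enabled': True, 'instructions': 'Answer briefly.'}
```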

This request clears a channel’s instructions:

<CodeGroup>
  ```bash cURL
  curl -X POST "https://api.anthropic.com/v1/organizations/claude_tag/slack_channels/slch_011CZkZmRt4vNq8sHbYw2KdX" \
    -H "content-type: application/json" \
    -H "x-api-key: $ANTHROPIC_API_KEY" \
    -H "anthropic-version: 2026-10-21" \
    -H "anthropic-beta: experimental-claude-tag-2026-10-21" \
    -d '{"settings": {"instructions": null}}'
  ```

  ```bash CLI
  ant beta:organization:claude-tag:slack-channels update \
    --id slch_011CZkZmRt4vNq8sHbYw2KdX \
    --settings '{instructions: null}'
  ```

  ```python Python
  import anthropic

  client = anthropic.Anthropic()

  channel = client.beta.organization.claude_tag.slack_channels.update(
      "slch_011CZkZmRt4vNq8sHbYw2KdX",
      settings={"instructions": None},
  )

  print(channel.settings.instructions)
  ```

  ```typescript TypeScript
  import Anthropic from "@anthropic-ai/sdk";

  const client = new Anthropic();

  const channel = await client.beta.organization.claudeTag.slackChannels.update(
    "slch_011CZkZmRt4vNq8sHbYw2KdX",
    { settings: { instructions: null } }
  );

  console.log(channel.settings.instructions);
  ```

  ```csharp C#
  using Anthropic;

  AnthropicClient client = new();

  var channel = await client.Beta.Organization.ClaudeTag.SlackChannels.Update(
      "slch_011CZkZmRt4vNq8sHbYw2KdX",
      new() { Settings = new() { Instructions = null } }
  );

  Console.WriteLine(channel.Settings.Instructions);
  ```

  ```go Go
  package main

  import (
  	"context"
  	"fmt"
  	"log"

  	"github.com/anthropics/anthropic-sdk-go/v2"
  	"github.com/anthropics/anthropic-sdk-go/v2/packages/param"
  )

  func main() {
  	client := anthropic.NewClient()

  	channel, err := client.Beta.Organization.ClaudeTag.SlackChannels.Update(
  		context.Background(),
  		"slch_011CZkZmRt4vNq8sHbYw2KdX",
  		anthropic.BetaOrganizationClaudeTagSlackChannelUpdateParams{
  			Settings: anthropic.BetaClaudeTagSettingsUpdateParam{
  				Instructions: param.Null[string](),
  			},
  		},
  	)
  	if err != nil {
  		log.Fatal(err)
  	}

  	fmt.Println(channel.Settings.Instructions)
  }
  ```

  ```java Java
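  import com.anthropic.client.AnthropicClient;
  import com.anthropic.client.okhttp.AnthropicOkHttpClient;
  import com.anthropic.models.beta.organization.claudetag.BetaClaudeTagSettingsUpdate;
  import com.anthropic.models.beta.organization.claudetag.slackchannels.SlackChannelUpdateParams;
  import java.util.Optional;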

  void main() {
      AnthropicClient client = AnthropicOkHttpClient.fromEnv();

      var params = SlackChannelUpdateParams.builder()
          .settings(BetaClaudeTagSettingsUpdate.builder()
              .instructions(Optional.empty())
              .build())
          .build();
      var channel = client.beta().organization().claudeTag().slackChannels()
          .update("slch_011CZkZmRt4vNq8sHbYw2KdX", params);

      IO.println(channel.settings().instructions().orElse(null));
  }
  ```

  ```php PHP
  use Anthropic\Beta\Organization\ClaudeTag\ClaudeTagSettingsUpdate;
  use Anthropic\Client;
  // ...

  $client = new Client();

  $channel = $client->beta->organization->claudeTag->slackChannels->update(
      id: 'slch_011CZkZmRt4vNq8sHbYw2KdX',
      settings: (new ClaudeTagSettingsUpdate())->withInstructions(null),
  );

  echo "{$channel->settings->instructions}\n";
  ```

  ```ruby Ruby
  require "anthropic"

  client = Anthropic::Client.new

  channel_id = "slch_011CZkZmRt4vNq8sHbYw2KdX"
  channel = client.beta.organization.claude_tag.slack_channels.update(
    channel_id,
    settings: { instructions: nil }
  )

  puts channel.settings.instructions
  ```

  ```rust Rust
  let client = Client::from_env()?;

  let params = SlackChannelUpdateParams::builder()
      .id("slch_011CZkZmRt4vNq8sHbYw2KdX")
      .settings(BetaClaudeTagSettingsUpdate::new().instructions(Nullable::Null))
      .build();
  let channel = client
      .beta()
      .organization()
      .claude_tag()
      .slack_channels()
      .update(params)
      .await?;

  println!("{:?}", channel.settings.instructions);
  ```
</CodeGroup>

The returned channel has no stored instructions, so only the inherited ones apply.

A request that clears either of these stored values returns `400`:

* The [reply mode](https://platform.claude.com/docs/en/manage-claude/claude-tag-api/setting-values#reply-mode), which sets how Claude takes part in a channel
* An environment that’s a [restricted runner pool](https://platform.claude.com/docs/en/manage-claude/claude-tag-api/setting-values#restricted-pools), which only some members may use and an organization owner chooses in claude.ai

## Turn Claude on only in approved channels

Any member can invite Claude to a public channel. To limit Claude to approved channels, turn it on in each of them and off by default.

### Turn Claude on in a channel

To turn Claude on in an approved channel, follow these steps:

1. [Set up the channel](https://platform.claude.com/docs/en/manage-claude/claude-tag-api#basic-usage) with `enabled` (`Enabled` in C# and Go) set to `true`. If it’s already set up, it keeps its other settings.
2. Right after that, [attach each Bundle](https://platform.claude.com/docs/en/manage-claude/claude-tag-api/bundles#attach) (a named set of access) that the channel needs, so its first session has its tools.

### Turn Claude off by default

<Warning>
  These steps turn Claude off in channels that are in use, so turn it on in your approved channels first.
</Warning>

These steps also turn Claude off in group direct messages. They might turn it off in an approved channel that’s shared across an Enterprise Grid.

To turn Claude off in all other channels, follow these steps once:

1. If [Claude Tag read-only mode](https://platform.claude.com/docs/en/manage-claude/claude-tag-api/read-only-mode) is on, ask an organization owner to turn it off.
2. Ask the owner to turn off the default, **Enable Claude Tag in Slack**, on the [**Slack** page of Claude Tag settings](https://claude.ai/admin-settings/claude-tag/channels/slack) in claude.ai.
3. To stop people from turning Claude on by hand, ask the owner to [turn on read-only mode](https://platform.claude.com/docs/en/manage-claude/claude-tag-api/read-only-mode#turn-on), which doesn’t block API requests.
4. [Audit every channel](https://platform.claude.com/docs/en/manage-claude/claude-tag-api/audit#audit-every-channel) and workspace. [Clear the setting](https://platform.claude.com/docs/en/manage-claude/claude-tag-api/settings#clear-a-setting) `enabled` (`Enabled` in C# and Go) on each workspace and each unapproved channel that stores `true`.

A channel that Claude is invited to later inherits the default, so Claude stays off there.

These steps don’t cover one-to-one direct messages. To limit those or a Grid’s shared channels, see [Limit Claude Tag to specific channels](https://claude.com/docs/claude-tag/admins/restrict-access#limit-claude-tag-to-specific-channels) in the Claude Tag documentation.
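
Step 4 is the part that you can script. This is a minimal sketch, assuming that your audit already collected the workspace and channel objects and that each one has `id` and `settings.enabled` attributes. The `clear_unapproved` name and its parameters are hypothetical.

```python
def clear_unapproved(client, workspaces, channels, approved_channel_ids):
    """Hypothetical helper: clear stored `enabled: true` outside approved channels."""
    claude_tag = client.beta.organization.claude_tag
    cleared = []

    # Assumption: each object exposes `id` and its stored `settings.enabled`.
    # A workspace that stores True turns Claude on in channels that inherit it.
    for workspace in workspaces:
        if workspace.settings.enabled is True:
            claude_tag.slack_workspaces.update(workspace.id, settings={"enabled": None})
            cleared.append(workspace.id)

    # Approved channels keep their stored True. A stored False is left alone.
    for channel in channels:
        if channel.id not in approved_channel_ids and channel.settings.enabled is True:
            claude_tag.slack_channels.update(channel.id, settings={"enabled": None})
            cleared.append(channel.id)

    return cleared
```

The sketch clears the value instead of storing `false`, so these workspaces and channels go back to inheriting the default.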

## Sync settings from version control

<Warning>
  A sync can end running sessions or let Claude answer where it didn’t before.
</Warning>

Before you sync, check for these changes:

* Changing a guest policy can end running sessions.
* Clearing a stored `enabled` value of `false` can turn Claude on.
* Clearing a guest policy of `restrict` can let Claude answer while a Slack guest is in the channel.
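
A dry run can flag these three cases before it sends anything. This is a minimal sketch, assuming that the stored settings and the planned changes are dictionaries shaped like the `settings` object in the requests on this page. The `sync_risks` helper is hypothetical.

```python
def sync_risks(stored, changes):
    """Hypothetical helper: list the planned changes that need a review."""
    # Assumption: both dicts use the request's JSON shape, and None means "clear".
    cleared = {name for name, value in changes.items() if value is None}
    risks = []

    if "guest_policy" in changes and changes["guest_policy"] != stored.get("guest_policy"):
        risks.append("can end running sessions")
    if "enabled" in cleared and stored.get("enabled") is False:
        risks.append("can turn Claude on")
    if "guest_policy" in cleared and stored.get("guest_policy") == {"type": "restrict"}:
        risks.append("can let Claude answer while a guest is present")

    return risks


print(sync_risks({"enabled": False}, {"enabled": None}))  # ['can turn Claude on']
```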

To make your channels match your configuration, follow these steps:

1. Key your configuration by Slack’s own IDs and use them to [find each channel](https://platform.claude.com/docs/en/manage-claude/claude-tag-api/settings#change-a-channel). Set up any channel that’s missing.
2. Compare each returned channel’s [stored values](https://platform.claude.com/docs/en/manage-claude/claude-tag-api/setting-values#stored-and-inherited) with your configuration.
3. Send the settings that differ, and clear the ones that your configuration doesn’t declare.

Step 3 has two exceptions:

* **Reply mode:** You can’t clear it, so leave it out unless your configuration declares one.
* **Restricted runner pool:** If the API refuses the environment with `runner_pool_restricted`, resend the other settings and report the difference to an organization owner.
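
Steps 2 and 3, with both exceptions, can be sketched for one channel as follows. Replace the `REPLY_MODE` placeholder with the reply mode's field name. The helpers, the `send` callable, and the `RunnerPoolRestricted` exception are hypothetical: `send` stands in for your update request and raises the exception when the API answers with `runner_pool_restricted`.

```python
REPLY_MODE = "<reply mode field name>"  # placeholder
ENVIRONMENT = "environment_id"


class RunnerPoolRestricted(Exception):
    """Hypothetical: raised by `send` on a `runner_pool_restricted` error."""


def plan_changes(stored, declared):
    """Return the settings to send. Assumes `declared` contains no None values."""
    changes = {name: value for name, value in declared.items() if stored.get(name) != value}
    for name, value in stored.items():
        # Clear undeclared settings, except the reply mode, which can't be cleared.
        if name not in declared and value is not None and name != REPLY_MODE:
            changes[name] = None
    return changes


def sync_channel(send, stored, declared):
    """Apply the plan and return the settings to report to an organization owner."""
    changes = plan_changes(stored, declared)
    if not changes:
        return []
    try:
        send(changes)
        return []
    except RunnerPoolRestricted:
        # The rejected request stored nothing, so resend without the environment.
        rest = {name: value for name, value in changes.items() if name != ENVIRONMENT}
        if rest:
            send(rest)
        return [ENVIRONMENT]


stored = {"enabled": True, "instructions": "Old text", REPLY_MODE: "placeholder"}
print(plan_changes(stored, {"enabled": False}))
# {'enabled': False, 'instructions': None}
```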

To stop most manual changes between runs, ask an organization owner to [turn on read-only mode](https://platform.claude.com/docs/en/manage-claude/claude-tag-api/read-only-mode#turn-on).

## Reference

<CardGroup cols={2}>
  <Card title="Slack channel endpoints" icon="code-brackets" href="https://platform.claude.com/docs/en/api/beta/organization/claude_tag/slack_channels">
    Look up the requests for a channel
  </Card>

  <Card title="Slack workspace endpoints" icon="code-brackets" href="https://platform.claude.com/docs/en/api/beta/organization/claude_tag/slack_workspaces">
    Look up the requests for a workspace
  </Card>

  <Card title="Claude Tag setting values and inheritance" icon="sliders" href="https://platform.claude.com/docs/en/manage-claude/claude-tag-api/setting-values">
    Look up each setting’s values, limits, and inheritance rule
  </Card>

  <Card title="Claude Tag channel and workspace rules" icon="book" href="https://platform.claude.com/docs/en/manage-claude/claude-tag-api/channel-rules">
    Look up setup, removal, and Enterprise Grid rules
  </Card>
</CardGroup>