---
title: Remove a channel from Claude Tag
url: https://platform.claude.com/docs/en/manage-claude/claude-tag-api/remove-a-channel
description: Delete a Slack channel's settings, sessions, and memory from Claude Tag.
featureMetadata:
  status: beta
  betaHeader: experimental-claude-tag-2026-10-21
---

> **Beta:** The Claude Tag API is available to Claude Enterprise organizations only.

Removing a channel deletes its data from Claude Tag, including its settings, sessions, and memory. The [Claude Tag API](https://platform.claude.com/docs/en/manage-claude/claude-tag-api) performs the same removal that an organization owner can perform in claude.ai. Removal doesn’t delete, archive, or change the Slack channel or any of its messages.

## When to remove a channel

Remove a channel when you:

* Retire a channel that used Claude
* No longer need a channel’s sessions or memory

To keep Claude out of a channel, don’t remove it. Instead, [change the channel’s settings](https://platform.claude.com/docs/en/manage-claude/claude-tag-api/settings#change-a-channel) to turn Claude off. To clear its settings but keep its sessions and memory, [reset the channel](https://platform.claude.com/docs/en/manage-claude/claude-tag-api/channel-rules#reset).
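
If you script channel cleanup, the choice among these three actions can be sketched as follows. The function `choose_action`, its parameters, and its return values are hypothetical names for illustration, not part of the API. The order of the checks is an assumption that favors the least destructive action.

```python
def choose_action(*, keep_claude_out: bool, keep_history: bool) -> str:
    """Hypothetical helper: pick turn_off, reset, or remove for one channel."""
    if keep_claude_out:
        # A removed channel inherits whether Claude is on, so change the setting instead.
        return "turn_off"
    if keep_history:
        # A reset clears the settings but keeps sessions and memory.
        return "reset"
    # Only remove when the sessions and memory are no longer needed.
    return "remove"


print(choose_action(keep_claude_out=False, keep_history=True))  # reset
```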

## How channel removal works

Removal deletes the following from Claude Tag:

* The channel’s stored settings and [Bundle attachments](https://platform.claude.com/docs/en/manage-claude/claude-tag-api/bundles#attach), but not the Bundles or their contents
* Its configuration that the API doesn’t expose, such as its own lists of plugins, skills, and [channel managers](https://claude.com/docs/claude-tag/concepts/glossary#channel-manager)
* Its [Claude Tag sessions](https://claude.com/docs/claude-tag/concepts/glossary#session) and their transcripts, including running sessions
* Its memory, which is what Claude keeps about the channel between sessions
* Its routines (scheduled tasks) and the artifacts published from the channel

Some data can remain, including the following:

* Some sessions that were restarted or expired, and their transcripts
* Artifacts that a person now owns or that were published before the channel got its [current ID](https://platform.claude.com/docs/en/manage-claude/claude-tag-api/channel-rules#id-changes)
* [Workspace notes](https://claude.com/docs/claude-tag/users/memory#channel-and-workspace-memory) that Claude saved from the channel
* Files on your self-hosted runners
* The memory and other data of a channel shared across an [Enterprise Grid](https://platform.claude.com/docs/en/manage-claude/claude-tag-api/channel-rules#enterprise-grid)

For other ways to delete data, see [Delete data or request deletion](https://claude.com/docs/claude-tag/concepts/data-lifecycle#delete-data-or-request-deletion) in the Claude Tag documentation.

A removed channel has no settings of its own, so it [inherits whether Claude is on](https://platform.claude.com/docs/en/manage-claude/claude-tag-api/setting-values#inheritance), for example from its Slack workspace. Removal doesn’t change the inherited value, and that value determines what happens next:

* **Off:** Claude stays off in the channel.
* **On:** Claude answers the next time someone mentions it. That mention sets the channel up again with a new ID, no settings of its own, and none of the deleted memory.
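
The following minimal sketch models these two outcomes locally, without calling the API. It shows why a channel with Claude turned off can become active again after removal. `ChannelRecord`, both functions, and the sample IDs are hypothetical. The sketch assumes that a channel’s own `enabled` value overrides the inherited one, and it uses `None` to mean that the channel has no value of its own.

```python
from dataclasses import dataclass, field
from typing import List, Optional


@dataclass
class ChannelRecord:
    """Hypothetical local model of a channel, not an API object."""
    channel_id: str
    enabled: Optional[bool] = None  # Assumption: None means "inherit".
    memory: List[str] = field(default_factory=list)


def claude_is_on(record: Optional[ChannelRecord], inherited: bool) -> bool:
    # A removed channel (record is None) has no settings, so it inherits.
    if record is None or record.enabled is None:
        return inherited
    # Assumption: the channel's own value wins over the inherited one.
    return record.enabled


def mention_after_removal(inherited: bool, new_id: str) -> Optional[ChannelRecord]:
    if not claude_is_on(None, inherited):
        return None  # Claude stays off in the channel.
    # The mention sets the channel up again: new ID, no settings, empty memory.
    return ChannelRecord(channel_id=new_id)


# Hypothetical IDs: Claude is off in the channel but on in its workspace.
before = ChannelRecord("slch_old", enabled=False, memory=["release notes"])
print(claude_is_on(before, inherited=True))  # False

after = mention_after_removal(inherited=True, new_id="slch_new")
print(claude_is_on(after, inherited=True))  # True
```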

## Basic usage

Turn Claude off in the channel, check what the channel inherits, and then remove it. The samples expect the Enterprise Admin API key from the [Claude Tag API prerequisites](https://platform.claude.com/docs/en/manage-claude/claude-tag-api#prerequisites) in the `ANTHROPIC_API_KEY` environment variable.

To protect channels in use, the API usually refuses a removal while Claude is on in the channel. A restricted compliance configuration is one exception.
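
The checks in the first two steps that follow can be combined into a preflight function, sketched here. `removal_blockers` and its parameters are hypothetical. The sketch assumes that you already looked up the channel’s and the workspace’s `enabled` values and pass them in as booleans.

```python
from typing import List


def removal_blockers(
    *,
    channel_enabled: bool,
    workspace_enabled: bool,
    must_stay_off: bool,
    grid_shared: bool = False,
    restricted_compliance: bool = False,
) -> List[str]:
    """Hypothetical preflight check. An empty list means no blocker was found."""
    blockers = []
    # With a restricted compliance configuration, removal works while Claude is on.
    if channel_enabled and not restricted_compliance:
        blockers.append("turn Claude off in the channel first")
    if must_stay_off:
        if grid_shared:
            # The workspace value isn't enough for a Grid-shared channel.
            blockers.append("keep the channel and limit Claude in it")
        elif workspace_enabled:
            # The removed channel would inherit "on" from its workspace.
            blockers.append("keep the channel: removal would turn Claude back on")
    return blockers


print(removal_blockers(channel_enabled=False, workspace_enabled=True, must_stay_off=True))
# ['keep the channel: removal would turn Claude back on']
```

An empty list covers only these checks. The API can still refuse the request under its other removal rules.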

<Steps>
  <Step title="Turn Claude off in the channel">
    Follow [Change a channel’s settings](https://platform.claude.com/docs/en/manage-claude/claude-tag-api/settings#change-a-channel) to find its `slch_` ID and set `enabled` (csharp, go: `Enabled`) to `false`.

    With a [restricted compliance configuration](https://platform.claude.com/docs/en/manage-claude/claude-tag-api/troubleshooting#compliance-configuration-restricted), such as zero data retention, you only need to find the ID. You can’t change the setting, and removal works even while Claude is on.
  </Step>

  <Step title="Check what the channel inherits">
    If Claude must stay off, call [List Slack Workspaces](https://platform.claude.com/docs/en/api/beta/organization/claude_tag/slack_workspaces/list) with `include_inherited` (java, php: `includeInherited`; csharp, go: `IncludeInherited`) set to `true` and find the channel’s workspace. If the workspace’s `enabled` (csharp, go: `Enabled`) setting is `true`, removal would turn Claude back on, so keep the channel.

    This check isn’t enough for a [channel shared across an Enterprise Grid](https://platform.claude.com/docs/en/manage-claude/claude-tag-api/setting-values#grid-inheritance). If Claude must stay off in such a channel, keep the channel and [limit Claude in it](https://claude.com/docs/claude-tag/admins/restrict-access#limit-claude-in-a-channel-shared-across-workspaces).
  </Step>

  <Step title="Send the removal request">
    <Warning>
      You can’t undo a removal, which [deletes the channel’s configuration, sessions, memory, routines, and artifacts](https://platform.claude.com/docs/en/manage-claude/claude-tag-api/remove-a-channel#after-removal).
    </Warning>

    Check the channel in claude.ai first, because removal also deletes configuration that the API doesn’t show, such as the channel’s list of plugins.

    Next, [export any transcripts](https://platform.claude.com/docs/en/manage-claude/compliance-sessions#retrieve-remote-sessions) that you must keep. Transcripts identify the channel by its [agent ID](https://platform.claude.com/docs/en/manage-claude/claude-tag-api/activity-feed-events#ids).

    Then, send a delete request with the `slch_` ID:

    <CodeGroup>
      ```bash cURL
      curl -X DELETE "https://api.anthropic.com/v1/organizations/claude_tag/slack_channels/slch_011CZkZmRt4vNq8sHbYw2KdX" \
        -H "x-api-key: $ANTHROPIC_API_KEY" \
        -H "anthropic-version: 2026-10-21" \
        -H "anthropic-beta: experimental-claude-tag-2026-10-21"
      ```

      ```bash CLI
      ant beta:organization:claude-tag:slack-channels delete \
        --id slch_011CZkZmRt4vNq8sHbYw2KdX
      ```

      ```python Python
      import anthropic

      # Reads the API key from ANTHROPIC_API_KEY.
      client = anthropic.Anthropic()

      deleted = client.beta.organization.claude_tag.slack_channels.delete(
          "slch_011CZkZmRt4vNq8sHbYw2KdX"
      )

      print(deleted.slack_channel_id)
      ```

      ```typescript TypeScript
      import Anthropic from "@anthropic-ai/sdk";

      // Reads the API key from ANTHROPIC_API_KEY.
      const client = new Anthropic();

      const deletedChannel = await client.beta.organization.claudeTag.slackChannels.delete(
        "slch_011CZkZmRt4vNq8sHbYw2KdX"
      );

      console.log(deletedChannel.slack_channel_id);
      ```

      ```csharp C#
      using System;
      using Anthropic;

      AnthropicClient client = new();

      var deletedChannel = await client.Beta.Organization.ClaudeTag.SlackChannels.Delete(
          "slch_011CZkZmRt4vNq8sHbYw2KdX"
      );

      Console.WriteLine(deletedChannel.SlackChannelID);
      ```

      ```go Go
      package main

      import (
      	"context"
      	"fmt"
      	"log"

      	"github.com/anthropics/anthropic-sdk-go/v2"
      )

      func main() {
      	client := anthropic.NewClient() // Reads ANTHROPIC_API_KEY.

      	deletedChannel, err := client.Beta.Organization.ClaudeTag.SlackChannels.Delete(
      		context.Background(),
      		"slch_011CZkZmRt4vNq8sHbYw2KdX",
      		anthropic.BetaOrganizationClaudeTagSlackChannelDeleteParams{},
      	)
      	if err != nil {
      		log.Fatal(err)
      	}

      	fmt.Println(deletedChannel.SlackChannelID)
      }
      ```

      ```java Java
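      import com.anthropic.client.AnthropicClient;
      import com.anthropic.client.okhttp.AnthropicOkHttpClient;

      void main() { // Compact source file, Java 25 or later.
          AnthropicClient client = AnthropicOkHttpClient.fromEnv();

          var deletedChannel = client.beta().organization().claudeTag().slackChannels()
              .delete("slch_011CZkZmRt4vNq8sHbYw2KdX");

          IO.println(deletedChannel.slackChannelId());
      }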
      ```

      ```php PHP
      <?php
      require 'vendor/autoload.php';

      use Anthropic\Client;

      $client = new Client();

      $deletedChannel = $client->beta->organization->claudeTag->slackChannels->delete(
          id: 'slch_011CZkZmRt4vNq8sHbYw2KdX',
      );

      echo "{$deletedChannel->slackChannelID}\n";
      ```

      ```ruby Ruby
      require "anthropic"

      client = Anthropic::Client.new

      deleted_channel = client.beta.organization.claude_tag.slack_channels.delete(
        "slch_011CZkZmRt4vNq8sHbYw2KdX"
      )

      puts deleted_channel.slack_channel_id
      ```

      ```rust Rust
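      // cargo add anthropic --features admin
      // Assumptions: the crate exports Client at its root and runs on Tokio.
      use anthropic::Client;

      #[tokio::main]
      async fn main() -> Result<(), Box<dyn std::error::Error>> {
          let client = Client::from_env()?;

          let deleted_channel = client
              .beta()
              .organization()
              .claude_tag()
              .slack_channels()
              .delete("slch_011CZkZmRt4vNq8sHbYw2KdX")
              .await?;

          if let Some(id) = &deleted_channel.slack_channel_id {
              println!("{id}");
          }

          Ok(())
      }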
      ```
    </CodeGroup>

    The response confirms the removal:

    ```json Response
    {
      "type": "slack_channel_deleted",
      "slack_channel_id": "slch_011CZkZmRt4vNq8sHbYw2KdX",
      "id": "slch_011CZkZmRt4vNq8sHbYw2KdX"
    }
    ```
  </Step>
</Steps>

After a successful removal, requests that use the channel’s ID return `404`. The channel’s settings and Bundle attachments are deleted immediately, and its other data is deleted in the background.

If the removal returns `400`, check the [channel removal rules](https://platform.claude.com/docs/en/manage-claude/claude-tag-api/channel-rules#cannot-remove). For other failures, see [Claude Tag API troubleshooting](https://platform.claude.com/docs/en/manage-claude/claude-tag-api/troubleshooting).
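
One way to handle these responses is sketched below with the Python standard library, reusing the URL and headers from the cURL sample. The function names, the return labels, and the offline `stub_send` helper are hypothetical. The sketch assumes that a `404` means the ID no longer (or never did) point to a channel, so it reports `not_found` rather than success.

```python
import io
import json
import urllib.error
import urllib.request

BASE_URL = "https://api.anthropic.com/v1/organizations/claude_tag/slack_channels"


def build_request(channel_id, api_key):
    # Same method, path, and headers as the cURL sample.
    return urllib.request.Request(
        f"{BASE_URL}/{channel_id}",
        method="DELETE",
        headers={
            "x-api-key": api_key,
            "anthropic-version": "2026-10-21",
            "anthropic-beta": "experimental-claude-tag-2026-10-21",
        },
    )


def remove_channel(channel_id, api_key, send=urllib.request.urlopen):
    """Hypothetical helper. With the default `send`, the removal can't be undone."""
    try:
        with send(build_request(channel_id, api_key), timeout=30) as response:
            body = json.load(response)
    except urllib.error.HTTPError as err:
        if err.code == 404:
            # Assumption: already removed, or the ID is wrong.
            return "not_found"
        if err.code == 400:
            # Check the channel removal rules before retrying.
            return "refused"
        raise  # Surface any other failure to the caller.
    if body.get("type") != "slack_channel_deleted":
        raise ValueError(f"unexpected response: {body}")
    return "removed"


def stub_send(status):
    """Hypothetical offline stand-in for urlopen. It sends nothing."""
    def send(request, timeout):
        if status != 200:  # Assumption: success is a 200 response.
            raise urllib.error.HTTPError(
                request.full_url, status, "stub", None, io.BytesIO()
            )
        return io.BytesIO(json.dumps({"type": "slack_channel_deleted"}).encode())
    return send


for status in (200, 400, 404):
    result = remove_channel(
        "slch_011CZkZmRt4vNq8sHbYw2KdX", "placeholder-key", send=stub_send(status)
    )
    print(status, result)
# 200 removed
# 400 refused
# 404 not_found
```

To send a real request, omit `send` and pass the value of `ANTHROPIC_API_KEY` as `api_key`.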

## Reference

<CardGroup cols={2}>
  <Card title="Remove Slack Channel" icon="code-brackets" href="https://platform.claude.com/docs/en/api/beta/organization/claude_tag/slack_channels/delete">
    Look up the endpoint’s parameters and responses
  </Card>

  <Card title="Claude Tag channel and workspace rules" icon="book" href="https://platform.claude.com/docs/en/manage-claude/claude-tag-api/channel-rules">
    Look up setup, removal, and Enterprise Grid rules
  </Card>
</CardGroup>
