---
title: Claude Tag Bundles
url: https://platform.claude.com/docs/en/manage-claude/claude-tag-api/bundles
description: Find Bundles, attach them to Slack channels or workspaces, change their instructions, and detach them.
featureMetadata:
  status: beta
  betaHeader: experimental-claude-tag-2026-10-21
---

> **Beta:** The Claude Tag API is available to Claude Enterprise organizations only.

A Bundle is a named set of access, such as connectors, repositories, plugins, credentials, and domains, with optional instructions for Claude. Attach a Bundle to a Slack channel or workspace so that Claude can work with a team’s tools there.

## When to use Bundles

Use Bundles when you:

* Want Claude to have the same access in several channels or across a workspace
* Want to grant teams access to their tools from an automated pipeline
* Need to take back access that you gave a channel or workspace
* Need to update the instructions for a set of tools

To give instructions to one channel or workspace instead, [change Claude Tag settings](https://platform.claude.com/docs/en/manage-claude/claude-tag-api/settings). If you already use Terraform, [manage Claude Tag with Terraform](https://platform.claude.com/docs/en/manage-claude/claude-tag-api/terraform).

## How Bundles work

For example, if you attach a Bundle named “Support tools” to your support channel, Claude can use it in that channel. If you attach it to the workspace, Claude can use it across the workspace, in both public and private channels. Each attachment is called a Bundle target.
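This rule can be modeled locally to reason about which Bundles reach a channel. The following is a minimal sketch, not API behavior: the `Attachment` type, the `bundles_for_channel` helper, and the IDs are hypothetical, and the model assumes a channel that belongs to a single workspace, so it ignores shared channels.

```python
from dataclasses import dataclass


@dataclass(frozen=True)
class Attachment:
    """Hypothetical local record of one Bundle target (not an SDK type)."""

    bundle_id: str
    target_type: str  # "slack_channel" or "slack_workspace"
    place_id: str  # The channel's or workspace's ID in the API


def bundles_for_channel(
    attachments: list[Attachment], channel_id: str, workspace_id: str
) -> set[str]:
    """Return the Bundles attached to the channel or to its workspace."""
    # Assumption: the channel isn't shared with another workspace.
    places = {("slack_channel", channel_id), ("slack_workspace", workspace_id)}
    return {a.bundle_id for a in attachments if (a.target_type, a.place_id) in places}


# Hypothetical IDs, shortened for readability.
attachments = [
    Attachment("capp_support", "slack_channel", "slch_support"),
    Attachment("capp_shared", "slack_workspace", "slws_main"),
]

# The support channel gets its own Bundle and the workspace's Bundle.
print(sorted(bundles_for_channel(attachments, "slch_support", "slws_main")))
# ['capp_shared', 'capp_support']

# Another channel in the workspace gets only the workspace's Bundle.
print(sorted(bundles_for_channel(attachments, "slch_sales", "slws_main")))
# ['capp_shared']
```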

Organization owners and Claude Tag admins can [create a Bundle in claude.ai](https://claude.com/docs/claude-tag/admins/add-connections#create-a-bundle). They can delete a Bundle only in claude.ai.

With the API, you can attach or detach a Bundle. You can also change parts of it, including the following:

* [Instructions for Claude](https://platform.claude.com/docs/en/manage-claude/claude-tag-api/bundles#instructions)
* [GitHub repositories](https://platform.claude.com/docs/en/manage-claude/claude-tag-bundle-repositories)
* [Plugins that a Bundle loads](https://platform.claude.com/docs/en/manage-claude/claude-tag-bundle-plugins)
* [Credentials for outside services](https://platform.claude.com/docs/en/manage-claude/claude-tag-api/credentials)
* [Allowed and blocked domains](https://platform.claude.com/docs/en/manage-claude/claude-tag-api/domains)

## Before you begin

In addition to the [Claude Tag API prerequisites](https://platform.claude.com/docs/en/manage-claude/claude-tag-api#prerequisites), you need the following:

* **Scopes:** The Enterprise Admin API key in `ANTHROPIC_API_KEY` needs `read:claude_tag` to read and `write:claude_tag` to make changes.
* **A channel or workspace that’s set up:** Only [channels and workspaces that are set up](https://platform.claude.com/docs/en/manage-claude/claude-tag-api/channel-rules#set-up-and-ownership) have an ID in the API. Attaching a Bundle never sets up a channel.
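If you call the API over plain HTTP instead of through an SDK, it can help to check for the key early and build the shared headers in one place. In this sketch, the header values come from the cURL examples on this page. The helper names are hypothetical, and mapping `GET` to the read scope and other methods to the write scope is an assumption.

```python
import os


def claude_tag_headers(send_json: bool = False) -> dict[str, str]:
    """Hypothetical helper: build the headers used by this page's cURL examples."""
    api_key = os.environ.get("ANTHROPIC_API_KEY")
    if not api_key:
        raise RuntimeError("Set ANTHROPIC_API_KEY to an Enterprise Admin API key.")

    headers = {
        "x-api-key": api_key,
        "anthropic-version": "2026-10-21",
        "anthropic-beta": "experimental-claude-tag-2026-10-21",
    }
    # Only requests with a JSON body, such as attach and update, send this header.
    if send_json:
        headers["content-type"] = "application/json"
    return headers


def required_scope(method: str) -> str:
    """Hypothetical helper: name the scope that a request likely needs."""
    # Assumption: GET only reads, and every other method makes a change.
    return "read:claude_tag" if method.upper() == "GET" else "write:claude_tag"
```

The helper only confirms that a key is set. It can’t tell whether the key has the right scopes.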

## Find a Bundle

List your organization’s Bundles to get a Bundle’s ID, which starts with `capp_`:

<CodeGroup>
  ```bash cURL
  curl "https://api.anthropic.com/v1/organizations/claude_tag/bundles" \
    -H "x-api-key: $ANTHROPIC_API_KEY" \
    -H "anthropic-version: 2026-10-21" \
    -H "anthropic-beta: experimental-claude-tag-2026-10-21"
  ```

  ```bash CLI
  ant beta:organization:claude-tag:bundles list
  ```

  ```python Python
  import anthropic

  client = anthropic.Anthropic()

  bundles = client.beta.organization.claude_tag.bundles.list()

  # Automatically fetches more pages as needed.
  for bundle in bundles:
      print(f"{bundle.id}: {bundle.display_name}")
  ```

  ```typescript TypeScript
  import Anthropic from "@anthropic-ai/sdk";

  const client = new Anthropic();

  const bundles = await client.beta.organization.claudeTag.bundles.list();

  for await (const bundle of bundles) {
    console.log(`${bundle.id}: ${bundle.display_name}`);
  }
  ```

  ```csharp C#
  using Anthropic;

  AnthropicClient client = new();

  var page = await client.Beta.Organization.ClaudeTag.Bundles.List();

  await foreach (var bundle in page.Paginate())
  {
      Console.WriteLine($"{bundle.ID}: {bundle.DisplayName}");
  }
  ```

  ```go Go
  package main

  import (
  	"context"
  	"fmt"
  	"log"

  	"github.com/anthropics/anthropic-sdk-go/v2"
  )

  func main() {
  	client := anthropic.NewClient()

  	bundles := client.Beta.Organization.ClaudeTag.Bundles.ListAutoPaging(
  		context.Background(),
  		anthropic.BetaOrganizationClaudeTagBundleListParams{},
  	)

  	for bundles.Next() {
  		bundle := bundles.Current()
  		fmt.Printf("%s: %s\n", bundle.ID, bundle.DisplayName)
  	}
  	if err := bundles.Err(); err != nil {
  		log.Fatal(err)
  	}
  }
  ```

  ```java Java
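  import com.anthropic.client.AnthropicClient;
  import com.anthropic.client.okhttp.AnthropicOkHttpClient;

  void main() {
      AnthropicClient client = AnthropicOkHttpClient.fromEnv();

      var bundles = client.beta().organization().claudeTag().bundles().list();

      // Automatically fetches more pages as needed.
      for (var bundle : bundles.autoPager()) {
          IO.println(bundle.id() + ": " + bundle.displayName());
      }
  }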
  ```

  ```php PHP
  <?php
  require_once __DIR__ . '/vendor/autoload.php';

  use Anthropic\Client;

  $client = new Client();

  $bundles = $client->beta->organization->claudeTag->bundles->list();

  // Automatically fetches more pages as needed.
  foreach ($bundles->pagingEachItem() as $bundle) {
      echo "{$bundle->id}: {$bundle->displayName}\n";
  }
  ```

  ```ruby Ruby
  require "anthropic"

  client = Anthropic::Client.new

  page = client.beta.organization.claude_tag.bundles.list

  page.auto_paging_each do |bundle|
    puts "#{bundle.id}: #{bundle.display_name}"
  end
  ```

  ```rust Rust
  // cargo add anthropic --features admin
  let client = Client::from_env()?;

  let params = BundleListParams::new();
  let mut bundles = client
      .beta()
      .organization()
      .claude_tag()
      .bundles()
      .list(params)
      .auto_pager();

  // Automatically fetches more pages as needed.
  while let Some(bundle) = bundles.try_next().await? {
      println!("{}: {}", bundle.id, bundle.display_name);
  }
  ```
</CodeGroup>

The response is a [paginated list](https://platform.claude.com/docs/en/manage-claude/claude-tag-api/rules-and-limits#pagination), newest first:

```json Response
{
  "data": [
    {
      "type": "bundle",
      "id": "capp_011CZkZjLP1cWxj5EtMmdgbq",
      "display_name": "Support tools",
      "description": "Issue tracker and the support runbooks repository.",
      "instructions": "Check the support runbooks before you answer a customer question.",
      "created_at": "2026-09-12T08:15:30Z",
      "updated_at": "2026-09-30T13:02:47Z"
    }
  ],
  "next_page": null
}
```
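A pipeline often knows a Bundle by its name rather than its ID. The following sketch looks up the ID with the same list call as the Python example. The `find_bundle_id` helper is hypothetical, and it raises an error unless exactly one Bundle matches.

```python
from typing import TYPE_CHECKING

if TYPE_CHECKING:
    import anthropic  # Imported for type hints only.


def find_bundle_id(client: "anthropic.Anthropic", display_name: str) -> str:
    """Hypothetical helper: return the ID of the one Bundle with this name."""
    # Iterating over the list result fetches more pages as needed.
    matches = [
        bundle.id
        for bundle in client.beta.organization.claude_tag.bundles.list()
        if bundle.display_name == display_name
    ]
    # Anything but one match is an error.
    if len(matches) != 1:
        raise LookupError(
            f"Expected one Bundle named {display_name!r}, found {len(matches)}."
        )
    return matches[0]
```

For example, call `find_bundle_id(anthropic.Anthropic(), "Support tools")` and pass the result to later requests.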

To read one Bundle, send its ID:

<CodeGroup>
  ```bash cURL
  curl "https://api.anthropic.com/v1/organizations/claude_tag/bundles/capp_011CZkZjLP1cWxj5EtMmdgbq" \
    -H "x-api-key: $ANTHROPIC_API_KEY" \
    -H "anthropic-version: 2026-10-21" \
    -H "anthropic-beta: experimental-claude-tag-2026-10-21"
  ```

  ```bash CLI
  ant beta:organization:claude-tag:bundles retrieve \
    --bundle-id capp_011CZkZjLP1cWxj5EtMmdgbq
  ```

  ```python Python
  import anthropic

  client = anthropic.Anthropic()

  bundle = client.beta.organization.claude_tag.bundles.retrieve(
      "capp_011CZkZjLP1cWxj5EtMmdgbq"
  )

  print(bundle.display_name)
  ```

  ```typescript TypeScript
  import Anthropic from "@anthropic-ai/sdk";

  const client = new Anthropic();

  const bundle = await client.beta.organization.claudeTag.bundles.retrieve(
    "capp_011CZkZjLP1cWxj5EtMmdgbq"
  );

  console.log(bundle.display_name);
  ```

  ```csharp C#
  using Anthropic;

  AnthropicClient client = new();

  var bundle = await client.Beta.Organization.ClaudeTag.Bundles.Retrieve(
      "capp_011CZkZjLP1cWxj5EtMmdgbq"
  );

  Console.WriteLine(bundle.DisplayName);
  ```

  ```go Go
  package main

  import (
  	"context"
  	"fmt"
  	"log"

  	"github.com/anthropics/anthropic-sdk-go/v2"
  )

  func main() {
  	client := anthropic.NewClient()

  	bundle, err := client.Beta.Organization.ClaudeTag.Bundles.Get(
  		context.Background(),
  		"capp_011CZkZjLP1cWxj5EtMmdgbq",
  		anthropic.BetaOrganizationClaudeTagBundleGetParams{},
  	)
  	if err != nil {
  		log.Fatal(err)
  	}
  	fmt.Println(bundle.DisplayName)
  }
  ```

  ```java Java
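  import com.anthropic.client.AnthropicClient;
  import com.anthropic.client.okhttp.AnthropicOkHttpClient;

  void main() {
      AnthropicClient client = AnthropicOkHttpClient.fromEnv();

      var bundle = client.beta().organization().claudeTag().bundles()
          .retrieve("capp_011CZkZjLP1cWxj5EtMmdgbq");

      IO.println(bundle.displayName());
  }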
  ```

  ```php PHP
  <?php
  require_once __DIR__ . '/vendor/autoload.php';

  use Anthropic\Client;

  $client = new Client();

  $bundle = $client->beta->organization->claudeTag->bundles->retrieve(
      bundleID: 'capp_011CZkZjLP1cWxj5EtMmdgbq',
  );

  echo "{$bundle->displayName}\n";
  ```

  ```ruby Ruby
  require "anthropic"

  client = Anthropic::Client.new

  bundle_id = "capp_011CZkZjLP1cWxj5EtMmdgbq"
  bundle = client.beta.organization.claude_tag.bundles.retrieve(bundle_id)

  puts bundle.display_name
  ```

  ```rust Rust
  use anthropic::Client;

  #[tokio::main]
  async fn main() -> anthropic::Result<()> {
      let client = Client::from_env()?;

      let bundle = client
          .beta()
          .organization()
          .claude_tag()
          .bundles()
          .retrieve("capp_011CZkZjLP1cWxj5EtMmdgbq")
          .await?;

      println!("{}", bundle.display_name);
      Ok(())
  }
  ```
</CodeGroup>

## Attach a Bundle

A channel’s members can use its Bundles through Claude, so attach sensitive Bundles only to private channels.

To attach a Bundle to a channel, first [find the channel’s `slch_` ID](https://platform.claude.com/docs/en/manage-claude/claude-tag-api/settings#change-a-channel), which differs from Slack’s own channel ID. Then send it as a Slack channel target:

<CodeGroup>
  ```bash cURL
  curl -X POST "https://api.anthropic.com/v1/organizations/claude_tag/bundles/capp_011CZkZjLP1cWxj5EtMmdgbq/targets" \
    -H "content-type: application/json" \
    -H "x-api-key: $ANTHROPIC_API_KEY" \
    -H "anthropic-version: 2026-10-21" \
    -H "anthropic-beta: experimental-claude-tag-2026-10-21" \
    -d '{
      "type": "slack_channel",
      "slack_channel_id": "slch_011CZkZmRt4vNq8sHbYw2KdX"
    }'
  ```

  ```bash CLI
  ant beta:organization:claude-tag:bundles:targets create \
    --bundle-id capp_011CZkZjLP1cWxj5EtMmdgbq \
    --target '{type: slack_channel, slack_channel_id: slch_011CZkZmRt4vNq8sHbYw2KdX}'
  ```

  ```python Python
  import anthropic

  client = anthropic.Anthropic()

  target = client.beta.organization.claude_tag.bundles.targets.create(
      "capp_011CZkZjLP1cWxj5EtMmdgbq",
      target={
          "type": "slack_channel",
          "slack_channel_id": "slch_011CZkZmRt4vNq8sHbYw2KdX",
      },
  )

  print(target.id)
  ```

  ```typescript TypeScript
  import Anthropic from "@anthropic-ai/sdk";

  const client = new Anthropic();

  const target = await client.beta.organization.claudeTag.bundles.targets.create(
    "capp_011CZkZjLP1cWxj5EtMmdgbq",
    { target: { type: "slack_channel", slack_channel_id: "slch_011CZkZmRt4vNq8sHbYw2KdX" } }
  );

  console.log(target.id);
  ```

  ```csharp C#
  using Anthropic;
  using Anthropic.Models.Beta.Organization.ClaudeTag.Bundles.Targets;

  AnthropicClient client = new();

  var target = await client.Beta.Organization.ClaudeTag.Bundles.Targets.Create(
      "capp_011CZkZjLP1cWxj5EtMmdgbq",
      new()
      {
          Target = new BetaClaudeTagSlackChannelBundleTargetCreate
          {
              SlackChannelID = "slch_011CZkZmRt4vNq8sHbYw2KdX",
          },
      }
  );

  Console.WriteLine(target.ID);
  ```

  ```go Go
  package main

  import (
  	"context"
  	"fmt"
  	"log"

  	"github.com/anthropics/anthropic-sdk-go/v2"
  )

  func main() {
  	client := anthropic.NewClient()

  	target, err := client.Beta.Organization.ClaudeTag.Bundles.Targets.New(
  		context.Background(),
  		"capp_011CZkZjLP1cWxj5EtMmdgbq",
  		anthropic.BetaOrganizationClaudeTagBundleTargetNewParams{
  			Target: anthropic.BetaClaudeTagBundleTargetCreateUnionParam{
  				OfSlackChannel: &anthropic.BetaClaudeTagSlackChannelBundleTargetCreateParam{
  					SlackChannelID: "slch_011CZkZmRt4vNq8sHbYw2KdX",
  				},
  			},
  		},
  	)
  	if err != nil {
  		log.Fatal(err)
  	}

  	fmt.Println(target.ID)
  }
  ```

  ```java Java
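  import com.anthropic.client.AnthropicClient;
  import com.anthropic.client.okhttp.AnthropicOkHttpClient;
  import com.anthropic.models.beta.organization.claudetag.bundles.targets.TargetCreateParams;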

  void main() {
      AnthropicClient client = AnthropicOkHttpClient.fromEnv();

      var params = TargetCreateParams.builder()
          .slackChannelTarget("slch_011CZkZmRt4vNq8sHbYw2KdX")
          .build();
      var target = client.beta().organization().claudeTag().bundles().targets()
          .create("capp_011CZkZjLP1cWxj5EtMmdgbq", params);

      IO.println(target.id());
  }
  ```

  ```php PHP
  <?php
  require_once __DIR__ . '/vendor/autoload.php';

  use Anthropic\Client;

  $client = new Client();

  $target = $client->beta->organization->claudeTag->bundles->targets->create(
      bundleID: 'capp_011CZkZjLP1cWxj5EtMmdgbq',
      target: [
          'type' => 'slack_channel',
          'slackChannelID' => 'slch_011CZkZmRt4vNq8sHbYw2KdX',
      ],
  );

  echo "{$target->id}\n";
  ```

  ```ruby Ruby
  require "anthropic"

  client = Anthropic::Client.new

  bundle_id = "capp_011CZkZjLP1cWxj5EtMmdgbq"
  target = client.beta.organization.claude_tag.bundles.targets.create(
    bundle_id,
    target: {
      type: :slack_channel,
      slack_channel_id: "slch_011CZkZmRt4vNq8sHbYw2KdX"
    }
  )

  puts target.id
  ```

  ```rust Rust
  use anthropic::{
      Client,
      types::beta::organization::claude_tag::bundles::targets::{
          BetaClaudeTagBundleTargetCreate, TargetCreateParams,
      },
  };

  #[tokio::main]
  async fn main() -> anthropic::Result<()> {
      let client = Client::from_env()?;

      let channel = BetaClaudeTagBundleTargetCreate::slack_channel("slch_011CZkZmRt4vNq8sHbYw2KdX");
      let params = TargetCreateParams::builder()
          .bundle_id("capp_011CZkZjLP1cWxj5EtMmdgbq")
          .target(channel)
          .build();
      let target = client
          .beta()
          .organization()
          .claude_tag()
          .bundles()
          .targets()
          .create(params)
          .await?;

      if let Some(id) = target.id() {
          println!("{id}");
      }
      Ok(())
  }
  ```
</CodeGroup>

The response is the Bundle target. To detach the Bundle later, you need both the target’s ID and the Bundle’s ID:

```json Response
{
  "type": "slack_channel",
  "id": "btgt_011CZkZpBv9yQd6wKhAr8MnU1CZkZwPd5fSj8tMxUr3ZcH",
  "slack_channel_id": "slch_011CZkZmRt4vNq8sHbYw2KdX",
  "created_at": "2026-10-19T16:21:44Z"
}
```
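The example response doesn’t include the Bundle’s ID, so a pipeline might save both IDs together when it attaches. The following is a minimal sketch that keeps them in a local JSON file. The `record_attachment` helper and the file format are hypothetical, and it assumes that only one process writes the file at a time.

```python
import json
from pathlib import Path


def record_attachment(path: Path, bundle_id: str, target_id: str) -> None:
    """Hypothetical helper: save the ID pair that a later detach needs."""
    # Assumption: a single writer, so the file isn't locked.
    records = json.loads(path.read_text()) if path.exists() else []

    entry = {"bundle_id": bundle_id, "target_id": target_id}
    # Skip pairs that are already saved, so reruns don't add duplicates.
    if entry not in records:
        records.append(entry)

    path.write_text(json.dumps(records, indent=2))
```

For example, after you attach, call `record_attachment(Path("attachments.json"), bundle_id, target.id)`, where `attachments.json` is a file name of your choice.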

A Bundle attached to a workspace also reaches the workspace’s channels, including public ones. To attach a Bundle to a workspace, get the workspace’s `slws_` ID from [List Slack Workspaces](https://platform.claude.com/docs/en/api/beta/organization/claude_tag/slack_workspaces/list). Then send it as a Slack workspace target:

<CodeGroup>
  ```bash cURL
  curl -X POST "https://api.anthropic.com/v1/organizations/claude_tag/bundles/capp_011CZkZjLP1cWxj5EtMmdgbq/targets" \
    -H "content-type: application/json" \
    -H "x-api-key: $ANTHROPIC_API_KEY" \
    -H "anthropic-version: 2026-10-21" \
    -H "anthropic-beta: experimental-claude-tag-2026-10-21" \
    -d '{
      "type": "slack_workspace",
      "slack_workspace_id": "slws_011CZkZnWa7xPc3uJfZe5LgT"
    }'
  ```

  ```bash CLI
  ant beta:organization:claude-tag:bundles:targets create \
    --bundle-id capp_011CZkZjLP1cWxj5EtMmdgbq \
    --target '{type: slack_workspace, slack_workspace_id: slws_011CZkZnWa7xPc3uJfZe5LgT}'
  ```

  ```python Python
  import anthropic

  client = anthropic.Anthropic()

  target = client.beta.organization.claude_tag.bundles.targets.create(
      "capp_011CZkZjLP1cWxj5EtMmdgbq",
      target={
          "type": "slack_workspace",
          "slack_workspace_id": "slws_011CZkZnWa7xPc3uJfZe5LgT",
      },
  )

  print(target.id)
  ```

  ```typescript TypeScript
  import Anthropic from "@anthropic-ai/sdk";

  const client = new Anthropic();

  const target = await client.beta.organization.claudeTag.bundles.targets.create(
    "capp_011CZkZjLP1cWxj5EtMmdgbq",
    { target: { type: "slack_workspace", slack_workspace_id: "slws_011CZkZnWa7xPc3uJfZe5LgT" } }
  );

  console.log(target.id);
  ```

  ```csharp C#
  using Anthropic;
  using Anthropic.Models.Beta.Organization.ClaudeTag.Bundles.Targets;

  AnthropicClient client = new();

  var target = await client.Beta.Organization.ClaudeTag.Bundles.Targets.Create(
      "capp_011CZkZjLP1cWxj5EtMmdgbq",
      new()
      {
          Target = new BetaClaudeTagSlackWorkspaceBundleTargetCreate
          {
              SlackWorkspaceID = "slws_011CZkZnWa7xPc3uJfZe5LgT",
          },
      }
  );

  Console.WriteLine(target.ID);
  ```

  ```go Go
  package main

  import (
  	"context"
  	"fmt"
  	"log"

  	"github.com/anthropics/anthropic-sdk-go/v2"
  )

  func main() {
  	client := anthropic.NewClient()

  	target, err := client.Beta.Organization.ClaudeTag.Bundles.Targets.New(
  		context.Background(),
  		"capp_011CZkZjLP1cWxj5EtMmdgbq",
  		anthropic.BetaOrganizationClaudeTagBundleTargetNewParams{
  			Target: anthropic.BetaClaudeTagBundleTargetCreateUnionParam{
  				OfSlackWorkspace: &anthropic.BetaClaudeTagSlackWorkspaceBundleTargetCreateParam{
  					SlackWorkspaceID: "slws_011CZkZnWa7xPc3uJfZe5LgT",
  				},
  			},
  		},
  	)
  	if err != nil {
  		log.Fatal(err)
  	}

  	fmt.Println(target.ID)
  }
  ```

  ```java Java
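  import com.anthropic.client.AnthropicClient;
  import com.anthropic.client.okhttp.AnthropicOkHttpClient;
  import com.anthropic.models.beta.organization.claudetag.bundles.targets.TargetCreateParams;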

  void main() {
      AnthropicClient client = AnthropicOkHttpClient.fromEnv();

      var params = TargetCreateParams.builder()
          .slackWorkspaceTarget("slws_011CZkZnWa7xPc3uJfZe5LgT")
          .build();
      var target = client.beta().organization().claudeTag().bundles().targets()
          .create("capp_011CZkZjLP1cWxj5EtMmdgbq", params);

      IO.println(target.id());
  }
  ```

  ```php PHP
  <?php
  require_once __DIR__ . '/vendor/autoload.php';

  use Anthropic\Client;

  $client = new Client();

  $target = $client->beta->organization->claudeTag->bundles->targets->create(
      bundleID: 'capp_011CZkZjLP1cWxj5EtMmdgbq',
      target: [
          'type' => 'slack_workspace',
          'slackWorkspaceID' => 'slws_011CZkZnWa7xPc3uJfZe5LgT',
      ],
  );

  echo "{$target->id}\n";
  ```

  ```ruby Ruby
  require "anthropic"

  client = Anthropic::Client.new

  bundle_id = "capp_011CZkZjLP1cWxj5EtMmdgbq"
  target = client.beta.organization.claude_tag.bundles.targets.create(
    bundle_id,
    target: {
      type: :slack_workspace,
      slack_workspace_id: "slws_011CZkZnWa7xPc3uJfZe5LgT"
    }
  )

  puts target.id
  ```

  ```rust Rust
  use anthropic::{
      Client,
      types::beta::organization::claude_tag::bundles::targets::{
          BetaClaudeTagBundleTargetCreate, TargetCreateParams,
      },
  };

  #[tokio::main]
  async fn main() -> anthropic::Result<()> {
      let client = Client::from_env()?;

      let workspace =
          BetaClaudeTagBundleTargetCreate::slack_workspace("slws_011CZkZnWa7xPc3uJfZe5LgT");
      let params = TargetCreateParams::builder()
          .bundle_id("capp_011CZkZjLP1cWxj5EtMmdgbq")
          .target(workspace)
          .build();
      let target = client
          .beta()
          .organization()
          .claude_tag()
          .bundles()
          .targets()
          .create(params)
          .await?;

      if let Some(id) = target.id() {
          println!("{id}");
      }
      Ok(())
  }
  ```
</CodeGroup>

After either request, Claude Tag tells [running sessions](https://claude.com/docs/claude-tag/concepts/glossary#session) in the channel or workspace that their access changed.

[Attaching a Bundle again](https://platform.claude.com/docs/en/manage-claude/claude-tag-api/bundle-rules-and-limits#attachments) in the same place returns the existing Bundle target. If a request fails, find the fix in [Claude Tag API troubleshooting](https://platform.claude.com/docs/en/manage-claude/claude-tag-api/troubleshooting).
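Because a repeat attachment returns the existing target, a pipeline can rerun the same list of places without creating duplicates. The following sketch attaches one Bundle to several channels and workspaces with the create call from the Python examples. The `build_target` and `attach_everywhere` helpers are hypothetical, and choosing the target type from the `slch_` or `slws_` prefix is an assumption based on the IDs on this page.

```python
from typing import TYPE_CHECKING

if TYPE_CHECKING:
    import anthropic  # Imported for type hints only.


def build_target(place_id: str) -> dict[str, str]:
    """Hypothetical helper: build the target body for a channel or workspace ID."""
    # Assumption: the ID prefix identifies the target type.
    if place_id.startswith("slch_"):
        return {"type": "slack_channel", "slack_channel_id": place_id}
    if place_id.startswith("slws_"):
        return {"type": "slack_workspace", "slack_workspace_id": place_id}
    raise ValueError(f"{place_id!r} isn't an slch_ or slws_ ID.")


def attach_everywhere(
    client: "anthropic.Anthropic", bundle_id: str, place_ids: list[str]
) -> dict[str, str]:
    """Hypothetical helper: attach a Bundle and map each place to its target ID."""
    # Check every ID first, so a malformed one stops the run before any request.
    targets = {place_id: build_target(place_id) for place_id in place_ids}

    api = client.beta.organization.claude_tag.bundles.targets
    return {
        place_id: api.create(bundle_id, target=target).id
        for place_id, target in targets.items()
    }
```

If a request fails partway through, the earlier attachments stay in place, and you can run the same list again.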

## Change a Bundle’s instructions

A Bundle’s instructions are separate from the instructions of a channel or workspace. Every place where the Bundle is attached shares the same text.

To replace the instructions, send text that follows the [rules for Bundle instructions](https://platform.claude.com/docs/en/manage-claude/claude-tag-api/bundle-rules-and-limits#instructions):

<CodeGroup>
  ```bash cURL
  curl -X POST "https://api.anthropic.com/v1/organizations/claude_tag/bundles/capp_011CZkZjLP1cWxj5EtMmdgbq" \
    -H "content-type: application/json" \
    -H "x-api-key: $ANTHROPIC_API_KEY" \
    -H "anthropic-version: 2026-10-21" \
    -H "anthropic-beta: experimental-claude-tag-2026-10-21" \
    -d '{"instructions": "Look for an open issue before you file one."}'
  ```

  ```bash CLI
  ant beta:organization:claude-tag:bundles update \
    --bundle-id capp_011CZkZjLP1cWxj5EtMmdgbq \
    --instructions "Look for an open issue before you file one."
  ```

  ```python Python
  import anthropic

  client = anthropic.Anthropic()

  bundle = client.beta.organization.claude_tag.bundles.update(
      "capp_011CZkZjLP1cWxj5EtMmdgbq",
      instructions="Look for an open issue before you file one.",
  )

  print(bundle.instructions)
  ```

  ```typescript TypeScript
  import Anthropic from "@anthropic-ai/sdk";

  const client = new Anthropic();

  const bundle = await client.beta.organization.claudeTag.bundles.update(
    "capp_011CZkZjLP1cWxj5EtMmdgbq",
    { instructions: "Look for an open issue before you file one." }
  );

  console.log(bundle.instructions);
  ```

  ```csharp C#
  using Anthropic;

  AnthropicClient client = new();

  var bundle = await client.Beta.Organization.ClaudeTag.Bundles.Update(
      "capp_011CZkZjLP1cWxj5EtMmdgbq",
      new() { Instructions = "Look for an open issue before you file one." }
  );

  Console.WriteLine(bundle.Instructions);
  ```

  ```go Go
  package main

  import (
  	"context"
  	"fmt"
  	"log"

  	"github.com/anthropics/anthropic-sdk-go/v2"
  )

  func main() {
  	client := anthropic.NewClient()

  	bundle, err := client.Beta.Organization.ClaudeTag.Bundles.Update(
  		context.Background(),
  		"capp_011CZkZjLP1cWxj5EtMmdgbq",
  		anthropic.BetaOrganizationClaudeTagBundleUpdateParams{
  			Instructions: anthropic.String("Look for an open issue before you file one."),
  		},
  	)
  	if err != nil {
  		log.Fatal(err)
  	}

  	fmt.Println(bundle.Instructions)
  }
  ```

  ```java Java
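  import com.anthropic.client.AnthropicClient;
  import com.anthropic.client.okhttp.AnthropicOkHttpClient;
  import com.anthropic.models.beta.organization.claudetag.bundles.BundleUpdateParams;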

  void main() {
      AnthropicClient client = AnthropicOkHttpClient.fromEnv();

      var params = BundleUpdateParams.builder()
          .instructions("Look for an open issue before you file one.")
          .build();
      var bundle = client.beta().organization().claudeTag().bundles()
          .update("capp_011CZkZjLP1cWxj5EtMmdgbq", params);

      IO.println(bundle.instructions().orElse(""));
  }
  ```

  ```php PHP
  <?php
  require_once __DIR__ . '/vendor/autoload.php';

  use Anthropic\Client;

  $client = new Client();

  // To clear the instructions, pass an empty string. This method omits null values, so passing null changes nothing.
  $bundle = $client->beta->organization->claudeTag->bundles->update(
      bundleID: 'capp_011CZkZjLP1cWxj5EtMmdgbq',
      instructions: 'Look for an open issue before you file one.',
  );

  echo "{$bundle->instructions}\n";
  ```

  ```ruby Ruby
  require "anthropic"

  client = Anthropic::Client.new

  bundle_id = "capp_011CZkZjLP1cWxj5EtMmdgbq"
  bundle = client.beta.organization.claude_tag.bundles.update(
    bundle_id,
    instructions: "Look for an open issue before you file one."
  )

  puts bundle.instructions
  ```

  ```rust Rust
  let client = Client::from_env()?;

  let params = BundleUpdateParams::new("capp_011CZkZjLP1cWxj5EtMmdgbq")
      .instructions("Look for an open issue before you file one.");
  let bundle = client
      .beta()
      .organization()
      .claude_tag()
      .bundles()
      .update(params)
      .await?;

  println!("{}", bundle.instructions.as_deref().unwrap_or("none"));
  ```
</CodeGroup>

Only sessions that start after the update get the new text.

To clear the instructions, send an empty string.
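If you keep the instructions in version control, a pipeline can send an update only when the text differs, and an empty string clears it. The following sketch uses the retrieve and update calls from the Python examples. The `sync_instructions` helper is hypothetical, and it treats missing instructions as an empty string.

```python
from typing import TYPE_CHECKING

if TYPE_CHECKING:
    import anthropic  # Imported for type hints only.


def sync_instructions(
    client: "anthropic.Anthropic", bundle_id: str, desired: str
) -> bool:
    """Hypothetical helper: update the instructions and report whether they changed."""
    bundles = client.beta.organization.claude_tag.bundles

    # Treat missing instructions as "".
    current = bundles.retrieve(bundle_id).instructions or ""
    if current == desired:
        return False

    # An empty string clears the instructions everywhere the Bundle is attached.
    bundles.update(bundle_id, instructions=desired)
    return True
```

For example, `sync_instructions(client, bundle_id, "")` clears the instructions if the Bundle has any. The read and the update are separate requests, so the update overwrites any edit made between them.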

## Detach a Bundle

Detaching removes one attachment. Claude keeps the Bundle’s access through any other attachment, such as one on the channel’s workspace. Running sessions might also keep the Bundle’s plugins and instructions.
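Before you detach, it can help to check whether a channel would still reach the Bundle another way. The following is a minimal sketch over a Bundle’s targets that you already have. The `remaining_targets` helper and the IDs are hypothetical. It assumes that workspace targets mirror the channel target response, with a `slack_workspace_id` field, and that the channel isn’t shared with another workspace.

```python
def remaining_targets(
    targets: list[dict], detach_id: str, channel_id: str, workspace_id: str
) -> list[str]:
    """Hypothetical helper: list other targets that still reach the channel."""
    return [
        target["id"]
        for target in targets
        if target["id"] != detach_id
        and (
            target.get("slack_channel_id") == channel_id
            # Assumption: workspace targets carry a slack_workspace_id field.
            or target.get("slack_workspace_id") == workspace_id
        )
    ]


# Hypothetical targets of one Bundle, with shortened IDs.
targets = [
    {"type": "slack_channel", "id": "btgt_1", "slack_channel_id": "slch_support"},
    {"type": "slack_workspace", "id": "btgt_2", "slack_workspace_id": "slws_main"},
]

# The workspace attachment still gives the channel access after the detach.
print(remaining_targets(targets, "btgt_1", "slch_support", "slws_main"))
# ['btgt_2']
```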

To check for other attachments and get the Bundle target’s ID, [see where a Bundle is attached](https://platform.claude.com/docs/en/manage-claude/claude-tag-api/audit#bundle-attachments). Send that ID with the Bundle’s ID:

<CodeGroup>
  ```bash cURL
  curl -X DELETE "https://api.anthropic.com/v1/organizations/claude_tag/bundles/capp_011CZkZjLP1cWxj5EtMmdgbq/targets/btgt_011CZkZpBv9yQd6wKhAr8MnU1CZkZwPd5fSj8tMxUr3ZcH" \
    -H "x-api-key: $ANTHROPIC_API_KEY" \
    -H "anthropic-version: 2026-10-21" \
    -H "anthropic-beta: experimental-claude-tag-2026-10-21"
  ```

  ```bash CLI
  ant beta:organization:claude-tag:bundles:targets delete \
    --bundle-id capp_011CZkZjLP1cWxj5EtMmdgbq \
    --target-id btgt_011CZkZpBv9yQd6wKhAr8MnU1CZkZwPd5fSj8tMxUr3ZcH
  ```

  ```python Python
  import anthropic

  client = anthropic.Anthropic()

  deleted_target = client.beta.organization.claude_tag.bundles.targets.delete(
      "btgt_011CZkZpBv9yQd6wKhAr8MnU1CZkZwPd5fSj8tMxUr3ZcH",
      bundle_id="capp_011CZkZjLP1cWxj5EtMmdgbq",
  )

  print(deleted_target.bundle_target_id)
  ```

  ```typescript TypeScript
  import Anthropic from "@anthropic-ai/sdk";

  const client = new Anthropic();

  const deletedTarget = await client.beta.organization.claudeTag.bundles.targets.delete(
    "btgt_011CZkZpBv9yQd6wKhAr8MnU1CZkZwPd5fSj8tMxUr3ZcH",
    { bundle_id: "capp_011CZkZjLP1cWxj5EtMmdgbq" }
  );

  console.log(deletedTarget.bundle_target_id);
  ```

  ```csharp C#
  using Anthropic;

  AnthropicClient client = new();

  var deletedTarget = await client.Beta.Organization.ClaudeTag.Bundles.Targets.Delete(
      "btgt_011CZkZpBv9yQd6wKhAr8MnU1CZkZwPd5fSj8tMxUr3ZcH",
      new() { BundleID = "capp_011CZkZjLP1cWxj5EtMmdgbq" }
  );

  Console.WriteLine(deletedTarget.BundleTargetID);
  ```

  ```go Go
  package main

  import (
  	"context"
  	"fmt"
  	"log"

  	"github.com/anthropics/anthropic-sdk-go/v2"
  )

  func main() {
  	client := anthropic.NewClient()

  	deletedTarget, err := client.Beta.Organization.ClaudeTag.Bundles.Targets.Delete(
  		context.Background(),
  		"btgt_011CZkZpBv9yQd6wKhAr8MnU1CZkZwPd5fSj8tMxUr3ZcH",
  		anthropic.BetaOrganizationClaudeTagBundleTargetDeleteParams{
  			BundleID: "capp_011CZkZjLP1cWxj5EtMmdgbq",
  		},
  	)
  	if err != nil {
  		log.Fatal(err)
  	}

  	fmt.Println(deletedTarget.BundleTargetID)
  }
  ```

  ```java Java
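  import com.anthropic.client.AnthropicClient;
  import com.anthropic.client.okhttp.AnthropicOkHttpClient;
  import com.anthropic.models.beta.organization.claudetag.bundles.targets.TargetDeleteParams;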

  void main() {
      AnthropicClient client = AnthropicOkHttpClient.fromEnv();

      var params = TargetDeleteParams.builder()
          .bundleId("capp_011CZkZjLP1cWxj5EtMmdgbq")
          .build();
      var deletedTarget = client.beta().organization().claudeTag().bundles().targets()
          .delete("btgt_011CZkZpBv9yQd6wKhAr8MnU1CZkZwPd5fSj8tMxUr3ZcH", params);

      IO.println(deletedTarget.bundleTargetId());
  }
  ```

  ```php PHP
  <?php
  require_once __DIR__ . '/vendor/autoload.php';

  use Anthropic\Client;

  $client = new Client();

  $deletedTarget = $client->beta->organization->claudeTag->bundles->targets->delete(
      targetID: 'btgt_011CZkZpBv9yQd6wKhAr8MnU1CZkZwPd5fSj8tMxUr3ZcH',
      bundleID: 'capp_011CZkZjLP1cWxj5EtMmdgbq',
  );

  echo "{$deletedTarget->bundleTargetID}\n";
  ```

  ```ruby Ruby
  require "anthropic"

  client = Anthropic::Client.new

  bundle_id = "capp_011CZkZjLP1cWxj5EtMmdgbq"
  target_id = "btgt_011CZkZpBv9yQd6wKhAr8MnU1CZkZwPd5fSj8tMxUr3ZcH"
  deleted_target = client.beta.organization.claude_tag.bundles.targets.delete(
    target_id,
    bundle_id: bundle_id
  )

  puts deleted_target.bundle_target_id
  ```

  ```rust Rust
  let client = Client::from_env()?;

  let params = TargetDeleteParams::builder()
      .bundle_id("capp_011CZkZjLP1cWxj5EtMmdgbq")
      .target_id("btgt_011CZkZpBv9yQd6wKhAr8MnU1CZkZwPd5fSj8tMxUr3ZcH")
      .build();
  let deleted_target = client
      .beta()
      .organization()
      .claude_tag()
      .bundles()
      .targets()
      .delete(params)
      .await?;

  if let Some(id) = &deleted_target.bundle_target_id {
      println!("{id}");
  }
  ```
</CodeGroup>

The response confirms that the Bundle target is deleted:

```json Response
{
  "type": "bundle_target_deleted",
  "bundle_target_id": "btgt_011CZkZpBv9yQd6wKhAr8MnU1CZkZwPd5fSj8tMxUr3ZcH",
  "id": "btgt_011CZkZpBv9yQd6wKhAr8MnU1CZkZwPd5fSj8tMxUr3ZcH"
}
```

Claude Tag tells running sessions in the channel or workspace that their access changed.
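Each request removes one attachment, so taking back access in several places takes one request per target. The following sketch loops over target IDs that you already collected, using the delete call from the Python example. The `detach_all` helper is hypothetical, and it assumes that every target ID belongs to the given Bundle.

```python
from typing import TYPE_CHECKING

if TYPE_CHECKING:
    import anthropic  # Imported for type hints only.


def detach_all(
    client: "anthropic.Anthropic", bundle_id: str, target_ids: list[str]
) -> list[str]:
    """Hypothetical helper: detach each target and return the confirmed IDs."""
    api = client.beta.organization.claude_tag.bundles.targets
    detached = []
    # dict.fromkeys drops repeated IDs and keeps the original order.
    for target_id in dict.fromkeys(target_ids):
        # Assumption: every target ID belongs to this Bundle.
        result = api.delete(target_id, bundle_id=bundle_id)
        detached.append(result.bundle_target_id)
    return detached
```

The sketch stops at the first failed request, so check which targets remain before you run it again.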

## Considerations

Plan for the following:

* **Shared channels differ:** Sharing a channel with another workspace [changes which Bundles apply there](https://claude.com/docs/claude-tag/admins/attach-to-scope#attach-to-a-channel).
* **You can’t read a Bundle’s secrets:** No endpoint returns a credential’s secret.
* **Some Bundles change only in claude.ai:** Use claude.ai to edit the contents of [Bundles that the API can’t change](https://platform.claude.com/docs/en/manage-claude/claude-tag-api/bundle-rules-and-limits#claude-ai-only).
* **On-call attachments can’t change:** The API can’t attach or detach the Bundle of an [on-call setup](https://claude.com/docs/claude-tag/admins/setup-oncall). It also can’t change attachments on a channel or workspace that the setup manages.

## Reference

<CardGroup cols={2}>
  <Card title="Bundle endpoints" icon="code-brackets" href="https://platform.claude.com/docs/en/api/beta/organization/claude_tag/bundles">
    List, get, update, attach, and detach Bundles
  </Card>

  <Card title="Claude Tag Bundle rules and limits" icon="stack" href="https://platform.claude.com/docs/en/manage-claude/claude-tag-api/bundle-rules-and-limits">
    Look up attachment rules, text rules, and Bundles that you can’t change
  </Card>

  <Card title="Claude Tag Activity Feed events" icon="clock" href="https://platform.claude.com/docs/en/manage-claude/claude-tag-api/activity-feed-events">
    Look up the events that a Bundle change records
  </Card>
</CardGroup>