---
title: Manage a Claude Tag Bundle's credentials
url: https://platform.claude.com/docs/en/manage-claude/claude-tag-api/credentials
description: Add, read, update, and delete the credentials that Claude uses to call outside services through a Bundle.
featureMetadata:
  status: beta
  betaHeader: experimental-claude-tag-2026-10-21
---

> **Beta:** The Claude Tag API is available to Claude Enterprise organizations only.

A [Claude Tag Bundle](https://platform.claude.com/docs/en/manage-claude/claude-tag-api/bundles) can hold credentials for outside services, such as your billing API, so that Claude can work with those services from Slack. With the Claude Tag API, your own systems add those credentials and rotate their secrets.

## When to use Bundle credentials

Use Bundle credentials when you:

* Want Claude to call a service that takes an API key, a password, or a private key
* Rotate secrets from a pipeline or a secrets manager
* Must audit which credentials a Bundle holds
* Need Claude to stop using a credential

If the service uses another authentication method, such as an OAuth sign-in or client secret, [add a connector to the Bundle in claude.ai](https://claude.com/docs/claude-tag/admins/add-connections#create-a-bundle). If it needs no credential, [allow its host](https://platform.claude.com/docs/en/manage-claude/claude-tag-api/domains#allow) instead. For GitHub, [add repositories to the Bundle](https://platform.claude.com/docs/en/manage-claude/claude-tag-bundle-repositories).

## How Bundle credentials work

Suppose a Bundle that’s attached to your support channel has a credential for `billing.example.com`. Claude runs a command such as `curl` to call that host over HTTPS. Claude Tag allows the request and adds to it either the secret itself or an access token that it obtains with the secret.

Claude Tag doesn’t give Claude the secret, and no response from this API includes it. Claude does read the service’s responses, so it sees the secret if the service echoes it back.
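The following sketch models that decision for a `bearer` credential. It isn’t Claude Tag’s implementation: `headers_to_add` is a hypothetical helper. The credential rules page defines the actual matching behavior.

```python
from urllib.parse import urlsplit


def headers_to_add(credential, url):
    """Hypothetical model: return the headers added to a request for `url`."""
    parts = urlsplit(url)
    host = parts.hostname or ""
    host_matches = host in credential["allowed_hosts"]
    # This sketch handles HTTPS requests to a listed host.
    if parts.scheme != "https" or not host_matches:
        return {}
    prefixes = credential["path_prefixes"]
    # An empty list covers every path.
    if prefixes and not any(parts.path.startswith(p) for p in prefixes):
        return {}
    return {h["name"]: h["value"] for h in credential["auth"]["headers"]}


# The secret is a placeholder. Claude Tag doesn't give Claude the stored value.
billing = {
    "allowed_hosts": ["billing.example.com"],
    "path_prefixes": [],
    "auth": {
        "type": "bearer",
        "headers": [{"name": "Authorization", "value": "Bearer placeholder-secret"}],
    },
}

print(headers_to_add(billing, "https://billing.example.com/invoices"))
# {'Authorization': 'Bearer placeholder-secret'}
print(headers_to_add(billing, "https://other.example.com/invoices"))
# {}
```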

## Before you begin

In addition to the [Claude Tag API prerequisites](https://platform.claude.com/docs/en/manage-claude/claude-tag-api#prerequisites), you need the following:

* **Scopes:** The Enterprise Admin API key in `ANTHROPIC_API_KEY` needs `read:claude_tag` to read and `write:claude_tag` to make changes.
* **A Bundle ID:** [Find a Bundle](https://platform.claude.com/docs/en/manage-claude/claude-tag-api/bundles#list-bundles) to get its `capp_` ID.
* **An attachment:** [Attach the Bundle](https://platform.claude.com/docs/en/manage-claude/claude-tag-api/bundles#attach) to each Slack channel or workspace where Claude should use its credentials.
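A pipeline can catch some setup mistakes before its first request. This minimal sketch uses a hypothetical `preflight` helper that checks only what’s visible locally: that the key is set and that the Bundle ID has the `capp_` prefix. It can’t confirm the key’s scopes or the Bundle’s attachments.

```python
import os


def preflight(env, bundle_id):
    """Hypothetical helper: return a list of local setup problems."""
    problems = []
    # Treat an empty value the same as a missing one.
    if not env.get("ANTHROPIC_API_KEY"):
        problems.append("ANTHROPIC_API_KEY is not set")
    if not bundle_id.startswith("capp_"):
        problems.append(f"{bundle_id!r} is not a capp_ Bundle ID")
    return problems


for problem in preflight(os.environ, "capp_011CZkZjLP1cWxj5EtMmdgbq"):
    print(problem)
```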

## Add a credential

Choose the credential’s type by the secret that you have:

| What you have | Type |
| ----- | ----- |
| An API key or token to send in an HTTP header | [`bearer`](https://platform.claude.com/docs/en/manage-claude/claude-tag-api/credential-rules#bearer) |
| A username and password | [`basic`](https://platform.claude.com/docs/en/manage-claude/claude-tag-api/credential-rules#basic) |
| The key file of a Google Cloud service account | [`gcp_service_account_key`](https://platform.claude.com/docs/en/manage-claude/claude-tag-api/credential-rules#service-account-key) |
| A private key for the OAuth 2.0 JSON Web Token (JWT) bearer flow | [`oauth2_jwt_bearer`](https://platform.claude.com/docs/en/manage-claude/claude-tag-api/credential-rules#jwt-bearer) |

Send a display name, the service’s hosts, and an `auth` (csharp, go: `Auth`) object that holds the secret. Claude can use the credential with every HTTP method. The credential covers every path on those hosts unless you send [path prefixes](https://platform.claude.com/docs/en/manage-claude/claude-tag-api/credential-rules#hosts-and-paths).

<Warning>
  Anyone who can work with Claude where the Bundle is attached can have Claude use the credential. Give the secret only the access that Claude needs.
</Warning>
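Path prefixes are one way to narrow where Claude can use a credential. This sketch builds a request body with and without them. The request field is named `path_prefixes`, as in the response; the `bearer_body` helper and the `/invoices` path are hypothetical.

```python
import json


def bearer_body(display_name, hosts, secret, path_prefixes=None):
    """Hypothetical helper: build the body for adding a bearer credential."""
    body = {
        "display_name": display_name,
        "allowed_hosts": list(hosts),
        "auth": {
            "type": "bearer",
            # The value is the whole header value, including the scheme.
            "headers": [{"name": "Authorization", "value": f"Bearer {secret}"}],
        },
    }
    # Leaving the field out covers every path.
    if path_prefixes:
        body["path_prefixes"] = list(path_prefixes)
    return body


# "/invoices" is a hypothetical path, and the secret is a placeholder.
scoped = bearer_body(
    "Billing API", ["billing.example.com"], "placeholder-secret", ["/invoices"]
)
print(json.dumps(scoped, indent=2))
```

Prefixes limit paths, not HTTP methods, so the secret’s own permissions at the service still matter.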

This request adds a `bearer` credential with the secret from the `BILLING_API_KEY` environment variable. Write the header’s whole value, including any scheme such as `Bearer`:

<CodeGroup>
  ```bash cURL
  curl -X POST "https://api.anthropic.com/v1/organizations/claude_tag/bundles/capp_011CZkZjLP1cWxj5EtMmdgbq/credentials" \
    -H "content-type: application/json" \
    -H "x-api-key: $ANTHROPIC_API_KEY" \
    -H "anthropic-version: 2026-10-21" \
    -H "anthropic-beta: experimental-claude-tag-2026-10-21" \
    -d @- <<EOF
  {
    "display_name": "Billing API",
    "allowed_hosts": ["billing.example.com"],
    "auth": {
      "type": "bearer",
      "headers": [
        {"name": "Authorization", "value": "Bearer $BILLING_API_KEY"}
      ]
    }
  }
  EOF
  ```

  ```bash CLI
  ant beta:organization:claude-tag:bundles:credentials create \
    --bundle-id capp_011CZkZjLP1cWxj5EtMmdgbq <<YAML
  display_name: Billing API
  allowed_hosts: [billing.example.com]
  auth:
    type: bearer
    headers:
      - name: Authorization
        value: "Bearer $BILLING_API_KEY"
  YAML
  ```

  ```python Python
  import os

  import anthropic

  client = anthropic.Anthropic()

  secret = os.environ["BILLING_API_KEY"]

  credential = client.beta.organization.claude_tag.bundles.credentials.create(
      "capp_011CZkZjLP1cWxj5EtMmdgbq",
      display_name="Billing API",
      allowed_hosts=["billing.example.com"],
      auth={
          "type": "bearer",
          "headers": [{"name": "Authorization", "value": f"Bearer {secret}"}],
      },
  )

  print(credential.id)
  ```

  ```typescript TypeScript
  import Anthropic from "@anthropic-ai/sdk";

  const client = new Anthropic();

  const secret = process.env.BILLING_API_KEY;
  if (!secret) {
    throw new Error("BILLING_API_KEY is not set");
  }

  const credential = await client.beta.organization.claudeTag.bundles.credentials.create(
    "capp_011CZkZjLP1cWxj5EtMmdgbq",
    {
      display_name: "Billing API",
      allowed_hosts: ["billing.example.com"],
      auth: {
        type: "bearer",
        headers: [{ name: "Authorization", value: `Bearer ${secret}` }]
      }
    }
  );

  console.log(credential.id);
  ```

  ```csharp C#
  using Anthropic;
  using Anthropic.Models.Beta.Organization.ClaudeTag.Bundles.Credentials;

  AnthropicClient client = new();

  var secret =
      Environment.GetEnvironmentVariable("BILLING_API_KEY")
      ?? throw new InvalidOperationException("Set BILLING_API_KEY.");

  var credential = await client.Beta.Organization.ClaudeTag.Bundles.Credentials.Create(
      "capp_011CZkZjLP1cWxj5EtMmdgbq",
      new()
      {
          DisplayName = "Billing API",
          AllowedHosts = ["billing.example.com"],
          Auth = new BetaClaudeTagBundleCredentialBearerAuthParam
          {
              Headers = [new() { Name = "Authorization", Value = $"Bearer {secret}" }],
          },
      }
  );

  Console.WriteLine(credential.ID);
  ```

  ```go Go
  package main

  import (
  	"context"
  	"fmt"
  	"log"
  	"os"

  	"github.com/anthropics/anthropic-sdk-go/v2"
  )

  func main() {
  	client := anthropic.NewClient()

  	billingKey, ok := os.LookupEnv("BILLING_API_KEY")
  	if !ok {
  		log.Fatal("BILLING_API_KEY is not set")
  	}

  	credential, err := client.Beta.Organization.ClaudeTag.Bundles.Credentials.New(
  		context.Background(),
  		"capp_011CZkZjLP1cWxj5EtMmdgbq",
  		anthropic.BetaOrganizationClaudeTagBundleCredentialNewParams{
  			DisplayName:  "Billing API",
  			AllowedHosts: []string{"billing.example.com"},
  			Auth: anthropic.BetaClaudeTagBundleCredentialAuthParamUnion{
  				OfBearer: &anthropic.BetaClaudeTagBundleCredentialBearerAuthParam{
  					Headers: []anthropic.BetaClaudeTagBundleCredentialHeaderParam{
  						{Name: "Authorization", Value: "Bearer " + billingKey},
  					},
  				},
  			},
  		},
  	)
  	if err != nil {
  		log.Fatal(err)
  	}

  	fmt.Println(credential.ID)
  }
  ```

  ```java Java
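  import com.anthropic.client.AnthropicClient;
  import com.anthropic.client.okhttp.AnthropicOkHttpClient;
  import com.anthropic.models.beta.organization.claudetag.bundles.credentials.BetaClaudeTagBundleCredentialHeaderParam;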
  import com.anthropic.models.beta.organization.claudetag.bundles.credentials.CredentialCreateParams;

  void main() {
      AnthropicClient client = AnthropicOkHttpClient.fromEnv();

      var billingApiKey = Objects.requireNonNull(System.getenv("BILLING_API_KEY"));
      var header = BetaClaudeTagBundleCredentialHeaderParam.builder()
          .name("Authorization")
          .value("Bearer " + billingApiKey)
          .build();
      var params = CredentialCreateParams.builder()
          .displayName("Billing API")
          .addAllowedHost("billing.example.com")
          .bearerAuth(List.of(header))
          .build();
      var credential = client.beta().organization().claudeTag().bundles().credentials()
          .create("capp_011CZkZjLP1cWxj5EtMmdgbq", params);

      IO.println(credential.id());
  }
  ```

  ```php PHP
  <?php

  require __DIR__ . '/vendor/autoload.php';

  use Anthropic\Client;

  $client = new Client();

  $apiKey = getenv('BILLING_API_KEY')
      ?: throw new \RuntimeException('BILLING_API_KEY is not set');

  $credential = $client->beta->organization->claudeTag->bundles->credentials->create(
      bundleID: 'capp_011CZkZjLP1cWxj5EtMmdgbq',
      displayName: 'Billing API',
      allowedHosts: ['billing.example.com'],
      auth: [
          'type' => 'bearer',
          'headers' => [
              ['name' => 'Authorization', 'value' => "Bearer {$apiKey}"],
          ],
      ],
  );

  echo "{$credential->id}\n";
  ```

  ```ruby Ruby
  require "anthropic"

  client = Anthropic::Client.new

  bundle_id = "capp_011CZkZjLP1cWxj5EtMmdgbq"
  credential = client.beta.organization.claude_tag.bundles.credentials.create(
    bundle_id,
    display_name: "Billing API",
    allowed_hosts: ["billing.example.com"],
    auth: {
      type: :bearer,
      headers: [
        { name: "Authorization", value: "Bearer #{ENV.fetch("BILLING_API_KEY")}" }
      ]
    }
  )

  puts credential.id
  ```

  ```rust Rust
  use anthropic::{
      Client,
      types::beta::organization::claude_tag::bundles::credentials::{
          BetaClaudeTagBundleCredentialAuthParam, BetaClaudeTagBundleCredentialHeaderParam,
          CredentialCreateParams,
      },
  };
  use anyhow::Context;

  #[tokio::main]
  async fn main() -> anyhow::Result<()> {
      // cargo add anthropic --features admin
      let client = Client::from_env()?;

      let api_key = std::env::var("BILLING_API_KEY").context("BILLING_API_KEY is not set")?;
      let header = BetaClaudeTagBundleCredentialHeaderParam::builder()
          .name("Authorization")
          .value(format!("Bearer {api_key}"))
          .build();
      let params = CredentialCreateParams::builder()
          .bundle_id("capp_011CZkZjLP1cWxj5EtMmdgbq")
          .display_name("Billing API")
          .allowed_hosts(["billing.example.com"])
          .auth(BetaClaudeTagBundleCredentialAuthParam::bearer([header]))
          .build();
      let credential = client
          .beta()
          .organization()
          .claude_tag()
          .bundles()
          .credentials()
          .create(params)
          .await?;

      println!("{}", credential.id);
      Ok(())
  }
  ```
</CodeGroup>
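The cURL and CLI examples paste the secret into a quoted string without escaping it, so a secret that contains `"` or `\` can produce an invalid body. This sketch shows the difference for JSON, using a made-up secret and a hypothetical `is_valid_json` helper. If your secrets can contain those characters, build the body with a serializer instead.

```python
import json


def is_valid_json(text):
    """Hypothetical helper: report whether `text` parses as JSON."""
    try:
        json.loads(text)
    except json.JSONDecodeError:
        return False
    return True


# A made-up secret with a double quote and a backslash.
secret = 'ab"c\\d'

# Pasting the secret in verbatim, as shell expansion in a heredoc does.
pasted = '{"name": "Authorization", "value": "Bearer %s"}' % secret

# Letting the serializer escape the special characters.
encoded = json.dumps({"name": "Authorization", "value": f"Bearer {secret}"})

print(is_valid_json(pasted))  # False
print(json.loads(encoded)["value"] == f"Bearer {secret}")  # True
```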

The response is the credential without the secret. Save its `id`, which you need to read, update, or delete the credential later:

```json Response
{
  "type": "bundle_credential",
  "id": "apc_01SvpyRQK3nN6eH9uhRA7n1q",
  "bundle_id": "capp_011CZkZjLP1cWxj5EtMmdgbq",
  "display_name": "Billing API",
  "allowed_hosts": ["billing.example.com"],
  "path_prefixes": [],
  "auth": {
    "type": "bearer",
    "headers": [{ "name": "Authorization" }]
  },
  "read_only": false,
  "last_used_at": null,
  "created_at": "2026-12-10T09:30:12Z",
  "updated_at": "2026-12-10T09:30:12Z"
}
```

The API doesn’t try the secret against the service. To test it, wait about a minute and then ask Claude to use the service in a channel where the Bundle is attached.

If the API returns an error, see [Claude Tag API troubleshooting](https://platform.claude.com/docs/en/manage-claude/claude-tag-api/troubleshooting#credential-errors).

## Read a Bundle’s credentials

List a Bundle’s credentials to audit them or to find an ID:

<CodeGroup>
  ```bash cURL
  curl "https://api.anthropic.com/v1/organizations/claude_tag/bundles/capp_011CZkZjLP1cWxj5EtMmdgbq/credentials" \
    -H "x-api-key: $ANTHROPIC_API_KEY" \
    -H "anthropic-version: 2026-10-21" \
    -H "anthropic-beta: experimental-claude-tag-2026-10-21"
  ```

  ```bash CLI
  ant beta:organization:claude-tag:bundles:credentials list \
    --bundle-id capp_011CZkZjLP1cWxj5EtMmdgbq
  ```

  ```python Python
  import anthropic

  client = anthropic.Anthropic()

  credentials = client.beta.organization.claude_tag.bundles.credentials.list(
      "capp_011CZkZjLP1cWxj5EtMmdgbq"
  )

  # Automatically fetches more pages as needed.
  for credential in credentials:
      print(credential.id, credential.display_name)
  ```

  ```typescript TypeScript
  import Anthropic from "@anthropic-ai/sdk";

  const client = new Anthropic();

  const credentials = await client.beta.organization.claudeTag.bundles.credentials.list(
    "capp_011CZkZjLP1cWxj5EtMmdgbq"
  );

  for await (const credential of credentials) {
    console.log(credential.id, credential.display_name);
  }
  ```

  ```csharp C#
  using Anthropic;

  AnthropicClient client = new();

  var page = await client.Beta.Organization.ClaudeTag.Bundles.Credentials.List(
      "capp_011CZkZjLP1cWxj5EtMmdgbq"
  );

  await foreach (var credential in page.Paginate())
  {
      Console.WriteLine($"{credential.ID} {credential.DisplayName}");
  }
  ```

  ```go Go
  package main

  import (
  	"context"
  	"fmt"
  	"log"

  	"github.com/anthropics/anthropic-sdk-go/v2"
  )

  func main() {
  	client := anthropic.NewClient()

  	credentials := client.Beta.Organization.ClaudeTag.Bundles.Credentials.ListAutoPaging(
  		context.Background(),
  		"capp_011CZkZjLP1cWxj5EtMmdgbq",
  		anthropic.BetaOrganizationClaudeTagBundleCredentialListParams{},
  	)

  	for credentials.Next() {
  		credential := credentials.Current()
  		fmt.Println(credential.ID, credential.DisplayName)
  	}
  	if err := credentials.Err(); err != nil {
  		log.Fatal(err)
  	}
  }
  ```

  ```java Java
  import com.anthropic.client.AnthropicClient;
  import com.anthropic.client.okhttp.AnthropicOkHttpClient;

  void main() {
      AnthropicClient client = AnthropicOkHttpClient.fromEnv();

      var credentials = client.beta().organization().claudeTag().bundles().credentials()
          .list("capp_011CZkZjLP1cWxj5EtMmdgbq");

      for (var credential : credentials.autoPager()) {
          IO.println(credential.id() + " " + credential.displayName());
      }
  }
  ```

  ```php PHP
  <?php

  require __DIR__ . '/vendor/autoload.php';

  use Anthropic\Client;

  $client = new Client();

  $credentials = $client->beta->organization->claudeTag->bundles->credentials->list(
      bundleID: 'capp_011CZkZjLP1cWxj5EtMmdgbq',
  );

  // Automatically fetches more pages as needed.
  foreach ($credentials->pagingEachItem() as $credential) {
      echo "{$credential->id} {$credential->displayName}\n";
  }
  ```

  ```ruby Ruby
  require "anthropic"

  client = Anthropic::Client.new

  bundle_id = "capp_011CZkZjLP1cWxj5EtMmdgbq"
  page = client.beta.organization.claude_tag.bundles.credentials.list(bundle_id)

  page.auto_paging_each do |credential|
    puts "#{credential.id} #{credential.display_name}"
  end
  ```

  ```rust Rust
  let client = Client::from_env()?;

  let params = CredentialListParams::new("capp_011CZkZjLP1cWxj5EtMmdgbq");
  let mut credentials = client
      .beta()
      .organization()
      .claude_tag()
      .bundles()
      .credentials()
      .list(params)
      .auto_pager();

  // Automatically fetches more pages as needed.
  while let Some(credential) = credentials.try_next().await? {
      println!("{} {}", credential.id, credential.display_name);
  }
  ```
</CodeGroup>

The response is a [paginated list](https://platform.claude.com/docs/en/manage-claude/claude-tag-api/rules-and-limits#pagination), newest first. It includes credentials that people added outside this API, such as in claude.ai.

The API can’t update or delete [read-only credentials](https://platform.claude.com/docs/en/manage-claude/claude-tag-api/credential-rules#read-only), such as credentials of a type that it can’t add. Their `read_only` (java, php: `readOnly`; csharp, go: `ReadOnly`) field is `true`.
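An audit can group the listed credentials by the fields in each object. This sketch works on credentials as plain dictionaries. The `audit` helper, its report keys, and the second sample credential are hypothetical.

```python
def audit(credentials):
    """Hypothetical helper: group credential IDs by what deserves a review."""
    report = {"read_only": [], "all_paths": []}
    for credential in credentials:
        # The API can't update or delete these.
        if credential["read_only"]:
            report["read_only"].append(credential["id"])
        # An empty list of prefixes covers every path.
        if not credential["path_prefixes"]:
            report["all_paths"].append(credential["id"])
    return report


sample = [
    {
        "id": "apc_01SvpyRQK3nN6eH9uhRA7n1q",
        "read_only": False,
        "path_prefixes": [],
    },
    {
        "id": "apc_hypothetical",  # Made-up credential for illustration.
        "read_only": True,
        "path_prefixes": ["/reports"],
    },
]

for finding, ids in audit(sample).items():
    print(finding, ids)
```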

To read one credential, send its ID:

<CodeGroup>
  ```bash cURL
  curl "https://api.anthropic.com/v1/organizations/claude_tag/bundles/capp_011CZkZjLP1cWxj5EtMmdgbq/credentials/apc_01SvpyRQK3nN6eH9uhRA7n1q" \
    -H "x-api-key: $ANTHROPIC_API_KEY" \
    -H "anthropic-version: 2026-10-21" \
    -H "anthropic-beta: experimental-claude-tag-2026-10-21"
  ```

  ```bash CLI
  ant beta:organization:claude-tag:bundles:credentials retrieve \
    --bundle-id capp_011CZkZjLP1cWxj5EtMmdgbq \
    --credential-id apc_01SvpyRQK3nN6eH9uhRA7n1q
  ```

  ```python Python
  import anthropic

  client = anthropic.Anthropic()

  credential = client.beta.organization.claude_tag.bundles.credentials.retrieve(
      "apc_01SvpyRQK3nN6eH9uhRA7n1q",
      bundle_id="capp_011CZkZjLP1cWxj5EtMmdgbq",
  )

  print(credential.display_name)
  ```

  ```typescript TypeScript
  import Anthropic from "@anthropic-ai/sdk";

  const client = new Anthropic();

  const credential = await client.beta.organization.claudeTag.bundles.credentials.retrieve(
    "apc_01SvpyRQK3nN6eH9uhRA7n1q",
    { bundle_id: "capp_011CZkZjLP1cWxj5EtMmdgbq" }
  );

  console.log(credential.display_name);
  ```

  ```csharp C#
  using Anthropic;

  AnthropicClient client = new();

  var credential = await client.Beta.Organization.ClaudeTag.Bundles.Credentials.Retrieve(
      "apc_01SvpyRQK3nN6eH9uhRA7n1q",
      new() { BundleID = "capp_011CZkZjLP1cWxj5EtMmdgbq" }
  );

  Console.WriteLine(credential.DisplayName);
  ```

  ```go Go
  package main

  import (
  	"context"
  	"fmt"
  	"log"

  	"github.com/anthropics/anthropic-sdk-go/v2"
  )

  func main() {
  	client := anthropic.NewClient()

  	credential, err := client.Beta.Organization.ClaudeTag.Bundles.Credentials.Get(
  		context.Background(),
  		"apc_01SvpyRQK3nN6eH9uhRA7n1q",
  		anthropic.BetaOrganizationClaudeTagBundleCredentialGetParams{
  			BundleID: "capp_011CZkZjLP1cWxj5EtMmdgbq",
  		},
  	)
  	if err != nil {
  		log.Fatal(err)
  	}

  	fmt.Println(credential.DisplayName)
  }
  ```

  ```java Java
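  import com.anthropic.client.AnthropicClient;
  import com.anthropic.client.okhttp.AnthropicOkHttpClient;
  import com.anthropic.models.beta.organization.claudetag.bundles.credentials.CredentialRetrieveParams;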

  void main() {
      AnthropicClient client = AnthropicOkHttpClient.fromEnv();

      var params = CredentialRetrieveParams.builder()
          .bundleId("capp_011CZkZjLP1cWxj5EtMmdgbq")
          .build();
      var credential = client.beta().organization().claudeTag().bundles().credentials()
          .retrieve("apc_01SvpyRQK3nN6eH9uhRA7n1q", params);

      IO.println(credential.displayName());
  }
  ```

  ```php PHP
  <?php

  require __DIR__ . '/vendor/autoload.php';

  use Anthropic\Client;

  $client = new Client();

  $credential = $client->beta->organization->claudeTag->bundles->credentials->retrieve(
      credentialID: 'apc_01SvpyRQK3nN6eH9uhRA7n1q',
      bundleID: 'capp_011CZkZjLP1cWxj5EtMmdgbq',
  );

  echo "{$credential->displayName}\n";
  ```

  ```ruby Ruby
  require "anthropic"

  client = Anthropic::Client.new

  bundle_id = "capp_011CZkZjLP1cWxj5EtMmdgbq"
  credential_id = "apc_01SvpyRQK3nN6eH9uhRA7n1q"
  credential = client.beta.organization.claude_tag.bundles.credentials.retrieve(
    credential_id,
    bundle_id: bundle_id
  )

  puts credential.display_name
  ```

  ```rust Rust
  let client = Client::from_env()?;

  let params = CredentialRetrieveParams::builder()
      .bundle_id("capp_011CZkZjLP1cWxj5EtMmdgbq")
      .credential_id("apc_01SvpyRQK3nN6eH9uhRA7n1q")
      .build();
  let credential = client
      .beta()
      .organization()
      .claude_tag()
      .bundles()
      .credentials()
      .retrieve(params)
      .await?;

  println!("{}", credential.display_name);
  ```
</CodeGroup>

## Update a credential

Update a credential to rotate its secret or to change its name, hosts, or paths. Fields that you leave out keep their values, and each list that you send replaces the stored list. Some [credential updates](https://platform.claude.com/docs/en/manage-claude/claude-tag-api/credential-rules#updates), such as adding a host, must also include the secret.
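Because lists are replaced rather than merged, sending only a new host drops the existing ones. This sketch models that behavior locally with a hypothetical `apply_update` helper and a made-up `reports.example.com` host. It leaves out `auth`, which a real request that adds a host must also send.

```python
def apply_update(stored, update):
    """Hypothetical model: sent fields replace stored ones, and the rest stay."""
    return {**stored, **update}


stored = {
    "display_name": "Billing API",
    "allowed_hosts": ["billing.example.com"],
    "path_prefixes": [],
}

# Sending only the new (made-up) host replaces the whole list.
replaced = apply_update(stored, {"allowed_hosts": ["reports.example.com"]})

# To add a host, send the current hosts plus the new one.
extended = apply_update(
    stored, {"allowed_hosts": stored["allowed_hosts"] + ["reports.example.com"]}
)

print(replaced["allowed_hosts"])  # ['reports.example.com']
print(extended["allowed_hosts"])  # ['billing.example.com', 'reports.example.com']
print(extended["display_name"])  # Billing API
```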

<Warning>
  Before you rotate, read the credential and check its hosts and settings, including any [token endpoint](https://platform.claude.com/docs/en/manage-claude/claude-tag-api/credential-rules#jwt-bearer). They apply to the new secret, and someone else might have changed them.
</Warning>
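A rotation job can automate that check by comparing the credential that it reads with the settings that it expects. In this minimal sketch, `find_drift` is a hypothetical helper and `unexpected.example.com` is a made-up host. It compares only hosts, paths, and the `auth` type, so extend it to other settings, such as a token endpoint, for the types that have them.

```python
def find_drift(credential, hosts, path_prefixes, auth_type):
    """Hypothetical helper: name the settings that differ from what you expect."""
    drift = []
    # Compare as sets, assuming that order doesn't matter.
    if set(credential["allowed_hosts"]) != set(hosts):
        drift.append("allowed_hosts")
    if set(credential["path_prefixes"]) != set(path_prefixes):
        drift.append("path_prefixes")
    if credential["auth"]["type"] != auth_type:
        drift.append("auth.type")
    return drift


# A credential that someone else changed (the second host is made up).
current = {
    "allowed_hosts": ["billing.example.com", "unexpected.example.com"],
    "path_prefixes": [],
    "auth": {"type": "bearer", "headers": [{"name": "Authorization"}]},
}

drift = find_drift(current, ["billing.example.com"], [], "bearer")
if drift:
    print("Stop the rotation and review:", drift)
```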

This request rotates a `bearer` secret. The `headers` list replaces the stored one, so send every header that the credential needs:

<CodeGroup>
  ```bash cURL
  curl -X POST "https://api.anthropic.com/v1/organizations/claude_tag/bundles/capp_011CZkZjLP1cWxj5EtMmdgbq/credentials/apc_01SvpyRQK3nN6eH9uhRA7n1q" \
    -H "content-type: application/json" \
    -H "x-api-key: $ANTHROPIC_API_KEY" \
    -H "anthropic-version: 2026-10-21" \
    -H "anthropic-beta: experimental-claude-tag-2026-10-21" \
    -d @- <<EOF
  {
    "auth": {
      "type": "bearer",
      "headers": [
        {"name": "Authorization", "value": "Bearer $NEW_BILLING_API_KEY"}
      ]
    }
  }
  EOF
  ```

  ```bash CLI
  ant beta:organization:claude-tag:bundles:credentials update \
    --bundle-id capp_011CZkZjLP1cWxj5EtMmdgbq \
    --credential-id apc_01SvpyRQK3nN6eH9uhRA7n1q <<YAML
  auth:
    type: bearer
    headers:
      - name: Authorization
        value: "Bearer $NEW_BILLING_API_KEY"
  YAML
  ```

  ```python Python
  import os

  import anthropic

  client = anthropic.Anthropic()

  secret = os.environ["NEW_BILLING_API_KEY"]

  credential = client.beta.organization.claude_tag.bundles.credentials.update(
      "apc_01SvpyRQK3nN6eH9uhRA7n1q",
      bundle_id="capp_011CZkZjLP1cWxj5EtMmdgbq",
      auth={
          "type": "bearer",
          "headers": [{"name": "Authorization", "value": f"Bearer {secret}"}],
      },
  )

  print(credential.id)
  ```

  ```typescript TypeScript
  import Anthropic from "@anthropic-ai/sdk";

  const client = new Anthropic();

  const secret = process.env.NEW_BILLING_API_KEY;
  if (!secret) {
    throw new Error("NEW_BILLING_API_KEY is not set");
  }

  const credential = await client.beta.organization.claudeTag.bundles.credentials.update(
    "apc_01SvpyRQK3nN6eH9uhRA7n1q",
    {
      bundle_id: "capp_011CZkZjLP1cWxj5EtMmdgbq",
      auth: {
        type: "bearer",
        headers: [{ name: "Authorization", value: `Bearer ${secret}` }]
      }
    }
  );

  console.log(credential.id);
  ```

  ```csharp C#
  using Anthropic;
  using Anthropic.Models.Beta.Organization.ClaudeTag.Bundles.Credentials;

  AnthropicClient client = new();

  var secret =
      Environment.GetEnvironmentVariable("NEW_BILLING_API_KEY")
      ?? throw new InvalidOperationException("Set NEW_BILLING_API_KEY.");

  var credential = await client.Beta.Organization.ClaudeTag.Bundles.Credentials.Update(
      "apc_01SvpyRQK3nN6eH9uhRA7n1q",
      new()
      {
          BundleID = "capp_011CZkZjLP1cWxj5EtMmdgbq",
          Auth = new BetaClaudeTagBundleCredentialBearerAuthParam
          {
              Headers = [new() { Name = "Authorization", Value = $"Bearer {secret}" }],
          },
      }
  );

  Console.WriteLine(credential.ID);
  ```

  ```go Go
  package main

  import (
  	"context"
  	"fmt"
  	"log"
  	"os"

  	"github.com/anthropics/anthropic-sdk-go/v2"
  )

  func main() {
  	client := anthropic.NewClient()

  	billingKey, ok := os.LookupEnv("NEW_BILLING_API_KEY")
  	if !ok {
  		log.Fatal("NEW_BILLING_API_KEY is not set")
  	}

  	credential, err := client.Beta.Organization.ClaudeTag.Bundles.Credentials.Update(
  		context.Background(),
  		"apc_01SvpyRQK3nN6eH9uhRA7n1q",
  		anthropic.BetaOrganizationClaudeTagBundleCredentialUpdateParams{
  			BundleID: "capp_011CZkZjLP1cWxj5EtMmdgbq",
  			Auth: anthropic.BetaClaudeTagBundleCredentialAuthUpdateUnionParam{
  				OfBearer: &anthropic.BetaClaudeTagBundleCredentialBearerAuthParam{
  					Headers: []anthropic.BetaClaudeTagBundleCredentialHeaderParam{
  						{Name: "Authorization", Value: "Bearer " + billingKey},
  					},
  				},
  			},
  		},
  	)
  	if err != nil {
  		log.Fatal(err)
  	}

  	fmt.Println(credential.ID)
  }
  ```

  ```java Java
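  import com.anthropic.client.AnthropicClient;
  import com.anthropic.client.okhttp.AnthropicOkHttpClient;
  import com.anthropic.models.beta.organization.claudetag.bundles.credentials.BetaClaudeTagBundleCredentialHeaderParam;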
  import com.anthropic.models.beta.organization.claudetag.bundles.credentials.CredentialUpdateParams;

  void main() {
      AnthropicClient client = AnthropicOkHttpClient.fromEnv();

      var billingApiKey = Objects.requireNonNull(System.getenv("NEW_BILLING_API_KEY"));
      var header = BetaClaudeTagBundleCredentialHeaderParam.builder()
          .name("Authorization")
          .value("Bearer " + billingApiKey)
          .build();
      var params = CredentialUpdateParams.builder()
          .bundleId("capp_011CZkZjLP1cWxj5EtMmdgbq")
          .bearerAuth(List.of(header))
          .build();
      var credential = client.beta().organization().claudeTag().bundles().credentials()
          .update("apc_01SvpyRQK3nN6eH9uhRA7n1q", params);

      IO.println(credential.id());
  }
  ```

  ```php PHP
  <?php

  require __DIR__ . '/vendor/autoload.php';

  use Anthropic\Client;

  $client = new Client();

  $apiKey = getenv('NEW_BILLING_API_KEY')
      ?: throw new \RuntimeException('NEW_BILLING_API_KEY is not set');

  $credential = $client->beta->organization->claudeTag->bundles->credentials->update(
      credentialID: 'apc_01SvpyRQK3nN6eH9uhRA7n1q',
      bundleID: 'capp_011CZkZjLP1cWxj5EtMmdgbq',
      auth: [
          'type' => 'bearer',
          'headers' => [
              ['name' => 'Authorization', 'value' => "Bearer {$apiKey}"],
          ],
      ],
  );

  echo "{$credential->id}\n";
  ```

  ```ruby Ruby
  require "anthropic"

  client = Anthropic::Client.new

  bundle_id = "capp_011CZkZjLP1cWxj5EtMmdgbq"
  credential_id = "apc_01SvpyRQK3nN6eH9uhRA7n1q"
  credential = client.beta.organization.claude_tag.bundles.credentials.update(
    credential_id,
    bundle_id: bundle_id,
    auth: {
      type: :bearer,
      headers: [
        { name: "Authorization", value: "Bearer #{ENV.fetch("NEW_BILLING_API_KEY")}" }
      ]
    }
  )

  puts credential.id
  ```

  ```rust Rust
  use anthropic::{
      Client,
      types::beta::organization::claude_tag::bundles::credentials::{
          BetaClaudeTagBundleCredentialAuthUpdate, BetaClaudeTagBundleCredentialHeaderParam,
          CredentialUpdateParams,
      },
  };
  use anyhow::Context;

  #[tokio::main]
  async fn main() -> anyhow::Result<()> {
      let client = Client::from_env()?;

      let api_key = std::env::var("NEW_BILLING_API_KEY").context("NEW_BILLING_API_KEY is not set")?;
      let header = BetaClaudeTagBundleCredentialHeaderParam::builder()
          .name("Authorization")
          .value(format!("Bearer {api_key}"))
          .build();
      let params = CredentialUpdateParams::builder()
          .bundle_id("capp_011CZkZjLP1cWxj5EtMmdgbq")
          .credential_id("apc_01SvpyRQK3nN6eH9uhRA7n1q")
          .auth(BetaClaudeTagBundleCredentialAuthUpdate::bearer([header]))
          .build();
      let credential = client
          .beta()
          .organization()
          .claude_tag()
          .bundles()
          .credentials()
          .update(params)
          .await?;

      println!("{}", credential.id);
      Ok(())
  }
  ```
</CodeGroup>

An API update keeps the credential’s ID. Claude Tag starts using the new secret within about a minute, including in work that’s in progress. Wait a few minutes before you revoke the old secret at the service.
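A rotation pipeline might order those steps as follows. In this sketch, `rotate` and its two callbacks are hypothetical stand-ins for your update request and the service’s own revocation step, and the 300-second wait is an assumed reading of “a few minutes.”

```python
import time


def rotate(update_credential, revoke_old_secret, wait_seconds=300, sleep=time.sleep):
    """Hypothetical helper: update, wait, and only then revoke the old secret."""
    # If the update raises, the old secret is never revoked.
    update_credential()
    # Assumption: 300 seconds leaves margin beyond the roughly one-minute switch.
    sleep(wait_seconds)
    revoke_old_secret()


# Record the order with stand-in callbacks instead of calling real services.
steps = []
rotate(
    update_credential=lambda: steps.append("update"),
    revoke_old_secret=lambda: steps.append("revoke"),
    sleep=lambda seconds: steps.append(f"wait {seconds}"),
)
print(steps)  # ['update', 'wait 300', 'revoke']
```

This order assumes that the service accepts both secrets during the wait.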

## Delete a credential

Within about a minute after you delete a credential, Claude loses the access that it gave. The secret still works at the service, so if it leaked, revoke it there too.

<Warning>
  Deleting a credential can’t be undone. To add it again, you need your own copy of the secret.
</Warning>

Delete read-only credentials in claude.ai. To delete any other credential, send its ID:

<CodeGroup>
  ```bash cURL
  curl -X DELETE "https://api.anthropic.com/v1/organizations/claude_tag/bundles/capp_011CZkZjLP1cWxj5EtMmdgbq/credentials/apc_01SvpyRQK3nN6eH9uhRA7n1q" \
    -H "x-api-key: $ANTHROPIC_API_KEY" \
    -H "anthropic-version: 2026-10-21" \
    -H "anthropic-beta: experimental-claude-tag-2026-10-21"
  ```

  ```bash CLI
  ant beta:organization:claude-tag:bundles:credentials delete \
    --bundle-id capp_011CZkZjLP1cWxj5EtMmdgbq \
    --credential-id apc_01SvpyRQK3nN6eH9uhRA7n1q
  ```

  ```python Python
  import anthropic

  client = anthropic.Anthropic()

  deleted = client.beta.organization.claude_tag.bundles.credentials.delete(
      "apc_01SvpyRQK3nN6eH9uhRA7n1q",
      bundle_id="capp_011CZkZjLP1cWxj5EtMmdgbq",
  )

  print(deleted.bundle_credential_id)
  ```

  ```typescript TypeScript
  import Anthropic from "@anthropic-ai/sdk";

  const client = new Anthropic();

  const deleted = await client.beta.organization.claudeTag.bundles.credentials.delete(
    "apc_01SvpyRQK3nN6eH9uhRA7n1q",
    { bundle_id: "capp_011CZkZjLP1cWxj5EtMmdgbq" }
  );

  console.log(deleted.bundle_credential_id);
  ```

  ```csharp C#
  using Anthropic;

  AnthropicClient client = new();

  var deleted = await client.Beta.Organization.ClaudeTag.Bundles.Credentials.Delete(
      "apc_01SvpyRQK3nN6eH9uhRA7n1q",
      new() { BundleID = "capp_011CZkZjLP1cWxj5EtMmdgbq" }
  );

  Console.WriteLine(deleted.BundleCredentialID);
  ```

  ```go Go
  package main

  import (
  	"context"
  	"fmt"
  	"log"

  	"github.com/anthropics/anthropic-sdk-go/v2"
  )

  func main() {
  	client := anthropic.NewClient()

  	deleted, err := client.Beta.Organization.ClaudeTag.Bundles.Credentials.Delete(
  		context.Background(),
  		"apc_01SvpyRQK3nN6eH9uhRA7n1q",
  		anthropic.BetaOrganizationClaudeTagBundleCredentialDeleteParams{
  			BundleID: "capp_011CZkZjLP1cWxj5EtMmdgbq",
  		},
  	)
  	if err != nil {
  		log.Fatal(err)
  	}

  	fmt.Println(deleted.BundleCredentialID)
  }
  ```

  ```java Java
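  import com.anthropic.client.AnthropicClient;
  import com.anthropic.client.okhttp.AnthropicOkHttpClient;
  import com.anthropic.models.beta.organization.claudetag.bundles.credentials.CredentialDeleteParams;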

  void main() {
      AnthropicClient client = AnthropicOkHttpClient.fromEnv();

      var params = CredentialDeleteParams.builder()
          .bundleId("capp_011CZkZjLP1cWxj5EtMmdgbq")
          .build();
      var deleted = client.beta().organization().claudeTag().bundles().credentials()
          .delete("apc_01SvpyRQK3nN6eH9uhRA7n1q", params);

      IO.println(deleted.bundleCredentialId());
  }
  ```

  ```php PHP
  <?php

  require __DIR__ . '/vendor/autoload.php';

  use Anthropic\Client;

  $client = new Client();

  $deleted = $client->beta->organization->claudeTag->bundles->credentials->delete(
      credentialID: 'apc_01SvpyRQK3nN6eH9uhRA7n1q',
      bundleID: 'capp_011CZkZjLP1cWxj5EtMmdgbq',
  );

  echo "{$deleted->bundleCredentialID}\n";
  ```

  ```ruby Ruby
  require "anthropic"

  client = Anthropic::Client.new

  bundle_id = "capp_011CZkZjLP1cWxj5EtMmdgbq"
  credential_id = "apc_01SvpyRQK3nN6eH9uhRA7n1q"
  deleted = client.beta.organization.claude_tag.bundles.credentials.delete(
    credential_id,
    bundle_id: bundle_id
  )

  puts deleted.bundle_credential_id
  ```

  ```rust Rust
  let client = Client::from_env()?;

  let params = CredentialDeleteParams::builder()
      .bundle_id("capp_011CZkZjLP1cWxj5EtMmdgbq")
      .credential_id("apc_01SvpyRQK3nN6eH9uhRA7n1q")
      .build();
  let deleted = client
      .beta()
      .organization()
      .claude_tag()
      .bundles()
      .credentials()
      .delete(params)
      .await?;

  println!("{}", deleted.bundle_credential_id);
  ```
</CodeGroup>

The response holds the deleted credential’s ID in `bundle_credential_id` (java: `bundleCredentialId`; php: `bundleCredentialID`; csharp, go: `BundleCredentialID`).
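A cleanup script can skip read-only credentials instead of sending requests that the API can’t complete. This minimal sketch uses a hypothetical `delete_if_allowed` helper, and `fake_delete` stands in for the delete request.

```python
def delete_if_allowed(credential, delete):
    """Hypothetical helper: return the deleted ID, or None if it was skipped."""
    # Read-only credentials must be deleted in claude.ai.
    if credential["read_only"]:
        return None
    response = delete(credential["id"])
    return response["bundle_credential_id"]


def fake_delete(credential_id):
    """Stand-in for the delete request, returning only the documented field."""
    return {"bundle_credential_id": credential_id}


editable = {"id": "apc_01SvpyRQK3nN6eH9uhRA7n1q", "read_only": False}
locked = {"id": "apc_hypothetical", "read_only": True}  # Made-up ID.

print(delete_if_allowed(editable, fake_delete))  # apc_01SvpyRQK3nN6eH9uhRA7n1q
print(delete_if_allowed(locked, fake_delete))  # None
```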

## Considerations

Plan for the following:

* **The API can change credentials that people added:** Any key with the `write:claude_tag` scope can update or delete them unless they’re read-only, so limit who holds such a key.
* **A credential’s ID can change:** When a person replaces a secret in claude.ai, the credential gets a new ID, and requests with the old ID return `404`. List the credentials to find the new ID.
* **Some organizations can’t add or update credentials:** [Organizations with restricted changes](https://platform.claude.com/docs/en/manage-claude/claude-tag-api/bundle-rules-and-limits#restricted-organizations) include ones that store data outside the US.
* **Some Bundles change only in claude.ai:** [Bundles that the API can’t change](https://platform.claude.com/docs/en/manage-claude/claude-tag-api/bundle-rules-and-limits#claude-ai-only) include the one that an [on-call setup](https://claude.com/docs/claude-tag/admins/setup-oncall) attaches.
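A pipeline that stores IDs might recover from a changed ID by falling back to the list. This sketch looks in the list for the display name that the pipeline stored, and it stops unless exactly one credential matches. `find_credential`, `NotFound`, the callbacks, and the new ID are hypothetical stand-ins for your retrieve and list requests.

```python
class NotFound(Exception):
    """Hypothetical stand-in for a 404 response."""


def find_credential(credential_id, display_name, retrieve, list_all):
    """Hypothetical helper: retrieve by ID, then fall back to the display name."""
    try:
        return retrieve(credential_id)
    except NotFound:
        # Stop unless exactly one credential has this display name.
        matches = [c for c in list_all() if c["display_name"] == display_name]
        if len(matches) != 1:
            raise LookupError(f"{len(matches)} credentials named {display_name!r}")
        return matches[0]


# Made-up state after a person replaced the secret in claude.ai.
store = {"apc_new_hypothetical": {"id": "apc_new_hypothetical", "display_name": "Billing API"}}


def retrieve(credential_id):
    if credential_id not in store:
        raise NotFound(credential_id)
    return store[credential_id]


found = find_credential(
    "apc_01SvpyRQK3nN6eH9uhRA7n1q", "Billing API", retrieve, lambda: store.values()
)
print(found["id"])  # apc_new_hypothetical
```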

## Reference

<CardGroup cols={2}>
  <Card title="Claude Tag credential fields and rules" icon="list" href="https://platform.claude.com/docs/en/manage-claude/claude-tag-api/credential-rules">
    Look up endpoints, fields, credential types, and limits
  </Card>

  <Card title="Claude Tag Activity Feed events" icon="clock" href="https://platform.claude.com/docs/en/manage-claude/claude-tag-api/activity-feed-events">
    Look up the events that a credential change records
  </Card>
</CardGroup>