---
title: Manage a Claude Tag Bundle's domains
url: https://platform.claude.com/docs/en/manage-claude/claude-tag-api/domains
description: Allow or block Claude's requests to a host, and read, update, or delete a Bundle's domain entries.
featureMetadata:
  status: beta
  betaHeader: experimental-claude-tag-2026-10-21
---

> **Beta:** The Claude Tag API is available to Claude Enterprise organizations only.

A domain entry allows or blocks Claude’s network requests to the hosts that it names. Add entries to a [Claude Tag Bundle](https://platform.claude.com/docs/en/manage-claude/claude-tag-api/bundles) to control which services Claude can reach.

## When to use domain entries

Use domain entries when you:

* Want Claude to call a service that needs no credential, such as a status API
* Need to stop Claude’s requests to a host
* Must audit which hosts a Bundle allows or blocks

If the service needs a key or password, [add a credential](https://platform.claude.com/docs/en/manage-claude/claude-tag-api/credentials#add) instead. Requests that a credential matches need no domain entry.

## How domain entries work

Suppose Claude runs `curl` in your support channel to check `status.example.com`. The request goes through [Agent Proxy](https://claude.com/docs/claude-tag/concepts/glossary#agent-proxy), Claude Tag’s network layer. An allow entry that matches the request lets it through, and a block entry refuses it.

If several entries or credentials match, the [order of precedence](https://platform.claude.com/docs/en/manage-claude/claude-tag-api/domain-rules#order) puts a channel’s Bundles ahead of its workspace’s Bundles. Among matches at the same level, a block entry wins.

If nothing matches, Agent Proxy follows the network access setting of the [channel’s environment](https://claude.com/docs/claude-tag/concepts/glossary#environment), the sandbox that Claude works in. There is one exception: if an entry names `status.example.com` and allows only some methods (as an allow entry does by default) or only some paths, Agent Proxy refuses unmatched requests to that host.
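
The following Python sketch models this decision order so that you can reason about a request before you change an entry. It is a simplification, not Agent Proxy’s implementation: `Entry` and `is_allowed` are hypothetical names, and the model covers only exact hosts and methods. It ignores ports, paths, wildcard hosts, conditions, and credentials.

```python
from dataclasses import dataclass
from typing import Optional


@dataclass(frozen=True)
class Entry:
    """Hypothetical, simplified domain entry with exact hosts and methods only."""

    action: str  # "allow" or "block"
    hosts: tuple[str, ...]
    methods: Optional[tuple[str, ...]] = None  # Assumption: None matches every method.

    def matches(self, host: str, method: str) -> bool:
        return host in self.hosts and (self.methods is None or method in self.methods)


def is_allowed(
    host: str,
    method: str,
    channel: list[Entry],
    workspace: list[Entry],
    environment_allows: bool,
) -> bool:
    # Check the channel's entries before the workspace's entries.
    for level in (channel, workspace):
        actions = {entry.action for entry in level if entry.matches(host, method)}
        if actions:
            # At the same level, a block entry wins.
            return "block" not in actions

    # Nothing matched, but a method-limited allow entry names the host: refuse.
    for entry in channel + workspace:
        if entry.action == "allow" and entry.methods is not None and host in entry.hosts:
            return False

    # Otherwise, fall back to the environment's network access setting.
    return environment_allows


channel = [Entry("allow", ("status.example.com",), ("GET", "HEAD", "OPTIONS"))]
workspace = [Entry("block", ("uploads.example.com",))]

print(is_allowed("status.example.com", "GET", channel, workspace, True))   # True
print(is_allowed("status.example.com", "POST", channel, workspace, True))  # False
print(is_allowed("uploads.example.com", "GET", channel, workspace, True))  # False
```

In this model, the `POST` request is refused even though the environment allows the host, because the allow entry names the host and lists only three methods.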

## Before you begin

In addition to the [Claude Tag API prerequisites](https://platform.claude.com/docs/en/manage-claude/claude-tag-api#prerequisites), you need the following:

* **Scopes:** The Enterprise Admin API key in `ANTHROPIC_API_KEY` needs `read:claude_tag` to read and `write:claude_tag` to make changes.
* **A Bundle ID:** [Find a Bundle](https://platform.claude.com/docs/en/manage-claude/claude-tag-api/bundles#list-bundles) to get its `capp_` ID.
* **An attachment:** [Attach the Bundle](https://platform.claude.com/docs/en/manage-claude/claude-tag-api/bundles#attach) to each channel or workspace where its entries should apply.

## Allow a host

Add an allow entry to let Claude reach a host. By default, the entry allows only `GET`, `HEAD`, and `OPTIONS` requests on port 443.

<Warning>
  If the environment already allows the host, an [allow entry can take access away](https://platform.claude.com/docs/en/manage-claude/claude-tag-api/domain-rules#allow-side-effects), such as by breaking client certificates or refusing `POST` requests. To keep a method or port working, list it in the [match fields](https://platform.claude.com/docs/en/manage-claude/claude-tag-api/domain-rules#match).
</Warning>

Send the hosts with the `allow` action:

<CodeGroup>
  ```bash cURL
  curl -X POST "https://api.anthropic.com/v1/organizations/claude_tag/bundles/capp_011CZkZjLP1cWxj5EtMmdgbq/domains" \
    -H "content-type: application/json" \
    -H "x-api-key: $ANTHROPIC_API_KEY" \
    -H "anthropic-version: 2026-10-21" \
    -H "anthropic-beta: experimental-claude-tag-2026-10-21" \
    -d '{
      "match": {"hosts": ["status.example.com"]},
      "action": {"type": "allow"}
    }'
  ```

  ```bash CLI
  ant beta:organization:claude-tag:bundles:domains create \
    --bundle-id capp_011CZkZjLP1cWxj5EtMmdgbq \
    --match '{hosts: [status.example.com]}' \
    --action '{type: allow}'
  ```

  ```python Python
  import anthropic

  client = anthropic.Anthropic()

  domain = client.beta.organization.claude_tag.bundles.domains.create(
      "capp_011CZkZjLP1cWxj5EtMmdgbq",
      match={"hosts": ["status.example.com"]},
      action={"type": "allow"},
  )

  print(domain.id)
  ```

  ```typescript TypeScript
  import Anthropic from "@anthropic-ai/sdk";

  const client = new Anthropic();

  const domain = await client.beta.organization.claudeTag.bundles.domains.create(
    "capp_011CZkZjLP1cWxj5EtMmdgbq",
    {
      match: { hosts: ["status.example.com"] },
      action: { type: "allow" }
    }
  );

  console.log(domain.id);
  ```

  ```csharp C#
  using Anthropic;
  using Anthropic.Models.Beta.Organization.ClaudeTag.Bundles.Domains;

  AnthropicClient client = new();

  var domain = await client.Beta.Organization.ClaudeTag.Bundles.Domains.Create(
      "capp_011CZkZjLP1cWxj5EtMmdgbq",
      new()
      {
          Match = new() { Hosts = ["status.example.com"] },
          Action = new BetaClaudeTagBundleDomainAllow(),
      }
  );

  Console.WriteLine(domain.ID);
  ```

  ```go Go
  package main

  import (
  	"context"
  	"fmt"
  	"log"

  	"github.com/anthropics/anthropic-sdk-go/v2"
  )

  func main() {
  	client := anthropic.NewClient()

  	domain, err := client.Beta.Organization.ClaudeTag.Bundles.Domains.New(
  		context.Background(),
  		"capp_011CZkZjLP1cWxj5EtMmdgbq",
  		anthropic.BetaOrganizationClaudeTagBundleDomainNewParams{
  			Match: anthropic.BetaClaudeTagBundleDomainMatchParam{
  				Hosts: []string{"status.example.com"},
  			},
  			Action: anthropic.BetaClaudeTagBundleDomainActionUnionParam{
  				OfAllow: &anthropic.BetaClaudeTagBundleDomainAllowParam{},
  			},
  		},
  	)
  	if err != nil {
  		log.Fatal(err)
  	}

  	fmt.Println(domain.ID)
  }
  ```

  ```java Java
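  import com.anthropic.client.AnthropicClient;
  import com.anthropic.client.okhttp.AnthropicOkHttpClient;
  import com.anthropic.models.beta.organization.claudetag.bundles.domains.BetaClaudeTagBundleDomainAllow;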
  import com.anthropic.models.beta.organization.claudetag.bundles.domains.BetaClaudeTagBundleDomainMatchParam;
  import com.anthropic.models.beta.organization.claudetag.bundles.domains.DomainCreateParams;

  void main() {
      AnthropicClient client = AnthropicOkHttpClient.fromEnv();

      var match = BetaClaudeTagBundleDomainMatchParam.builder()
          .addHost("status.example.com")
          .build();
      var params = DomainCreateParams.builder()
          .match(match)
          .action(BetaClaudeTagBundleDomainAllow.builder().build())
          .build();
      var domain = client.beta().organization().claudeTag().bundles().domains()
          .create("capp_011CZkZjLP1cWxj5EtMmdgbq", params);

      IO.println(domain.id());
  }
  ```

  ```php PHP
  <?php

  require_once __DIR__ . '/vendor/autoload.php';

  use Anthropic\Client;

  $client = new Client();

  $domain = $client->beta->organization->claudeTag->bundles->domains->create(
      bundleID: 'capp_011CZkZjLP1cWxj5EtMmdgbq',
      match: ['hosts' => ['status.example.com']],
      action: ['type' => 'allow'],
  );

  echo "{$domain->id}\n";
  ```

  ```ruby Ruby
  require "anthropic"

  client = Anthropic::Client.new

  bundle_id = "capp_011CZkZjLP1cWxj5EtMmdgbq"
  domain = client.beta.organization.claude_tag.bundles.domains.create(
    bundle_id,
    match: { hosts: ["status.example.com"] },
    action: { type: :allow }
  )

  puts domain.id
  ```

  ```rust Rust
  use anthropic::{
      Client,
      types::beta::organization::claude_tag::bundles::domains::{
          BetaClaudeTagBundleDomainAction, BetaClaudeTagBundleDomainMatchParam, DomainCreateParams,
      },
  };

  #[tokio::main]
  async fn main() -> anthropic::Result<()> {
      // cargo add anthropic --features admin
      let client = Client::from_env()?;

      let params = DomainCreateParams::builder()
          .bundle_id("capp_011CZkZjLP1cWxj5EtMmdgbq")
          .request_match(BetaClaudeTagBundleDomainMatchParam::new([
              "status.example.com",
          ]))
          .action(BetaClaudeTagBundleDomainAction::allow())
          .build();
      let domain = client
          .beta()
          .organization()
          .claude_tag()
          .bundles()
          .domains()
          .create(params)
          .await?;

      println!("{}", domain.id);
      Ok(())
  }
  ```
</CodeGroup>

The response is the entry with its ID and the defaults filled in:

```json Response
{
  "type": "bundle_domain",
  "id": "apr_01Tk7mWb4XcQ9dF2yLs8Vn3e",
  "bundle_id": "capp_011CZkZjLP1cWxj5EtMmdgbq",
  "match": {
    "hosts": ["status.example.com"],
    "ports": [443],
    "methods": ["GET", "HEAD", "OPTIONS"],
    "path_patterns": null,
    "condition": null
  },
  "action": { "type": "allow" },
  "read_only": false,
  "created_at": "2026-12-16T10:12:45Z",
  "updated_at": "2026-12-16T10:12:45Z"
}
```

To match subdomains, use a [wildcard host](https://platform.claude.com/docs/en/manage-claude/claude-tag-api/domain-rules#hosts). To match only some paths, add [path patterns](https://platform.claude.com/docs/en/manage-claude/claude-tag-api/domain-rules#path-patterns).
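
To keep another method or port working, you can list it next to the defaults. This minimal sketch builds such a request body. It assumes that the create request accepts `ports` and `methods` under `match` with the names that the response uses, and that a list you send replaces the default instead of extending it. The `allow_body` helper and port 8443 are hypothetical.

```python
import json

# Defaults that an allow entry gets when you omit these fields.
DEFAULT_METHODS = ["GET", "HEAD", "OPTIONS"]
DEFAULT_PORTS = [443]


def allow_body(hosts, extra_methods=(), extra_ports=()):
    """Hypothetical helper: build an allow body that keeps the defaults and adds extras."""
    return {
        "match": {
            "hosts": list(hosts),
            # Assumption: a sent list replaces the default, so repeat the defaults.
            # dict.fromkeys drops duplicates and keeps the order.
            "ports": list(dict.fromkeys([*DEFAULT_PORTS, *extra_ports])),
            "methods": list(dict.fromkeys([*DEFAULT_METHODS, *extra_methods])),
        },
        "action": {"type": "allow"},
    }


body = allow_body(["status.example.com"], extra_methods=["POST"], extra_ports=[8443])
print(json.dumps(body, indent=2))
```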

If your request fails, see [Claude Tag API troubleshooting](https://platform.claude.com/docs/en/manage-claude/claude-tag-api/troubleshooting#domain-errors).

## Block a host

Add a block entry to refuse requests to a host that Claude could otherwise reach. By default, the entry matches every port, method, and path.

<Warning>
  A block entry doesn’t stop every way of reaching a host, such as opening a page with Claude’s fetch tool. Before you rely on one, check the [requests that domain entries don’t cover](https://platform.claude.com/docs/en/manage-claude/claude-tag-api/domain-rules#not-covered).
</Warning>

Send the hosts with the `block` action:

<CodeGroup>
  ```bash cURL
  curl -X POST "https://api.anthropic.com/v1/organizations/claude_tag/bundles/capp_011CZkZjLP1cWxj5EtMmdgbq/domains" \
    -H "content-type: application/json" \
    -H "x-api-key: $ANTHROPIC_API_KEY" \
    -H "anthropic-version: 2026-10-21" \
    -H "anthropic-beta: experimental-claude-tag-2026-10-21" \
    -d '{
      "match": {"hosts": ["uploads.example.com"]},
      "action": {"type": "block"}
    }'
  ```

  ```bash CLI
  ant beta:organization:claude-tag:bundles:domains create \
    --bundle-id capp_011CZkZjLP1cWxj5EtMmdgbq \
    --match '{hosts: [uploads.example.com]}' \
    --action '{type: block}'
  ```

  ```python Python
  import anthropic

  client = anthropic.Anthropic()

  domain = client.beta.organization.claude_tag.bundles.domains.create(
      "capp_011CZkZjLP1cWxj5EtMmdgbq",
      match={"hosts": ["uploads.example.com"]},
      action={"type": "block"},
  )

  print(domain.id)
  ```

  ```typescript TypeScript
  import Anthropic from "@anthropic-ai/sdk";

  const client = new Anthropic();

  const domain = await client.beta.organization.claudeTag.bundles.domains.create(
    "capp_011CZkZjLP1cWxj5EtMmdgbq",
    {
      match: { hosts: ["uploads.example.com"] },
      action: { type: "block" }
    }
  );

  console.log(domain.id);
  ```

  ```csharp C#
  using Anthropic;
  using Anthropic.Models.Beta.Organization.ClaudeTag.Bundles.Domains;

  AnthropicClient client = new();

  var domain = await client.Beta.Organization.ClaudeTag.Bundles.Domains.Create(
      "capp_011CZkZjLP1cWxj5EtMmdgbq",
      new()
      {
          Match = new() { Hosts = ["uploads.example.com"] },
          Action = new BetaClaudeTagBundleDomainBlock(),
      }
  );

  Console.WriteLine(domain.ID);
  ```

  ```go Go
  package main

  import (
  	"context"
  	"fmt"
  	"log"

  	"github.com/anthropics/anthropic-sdk-go/v2"
  )

  func main() {
  	client := anthropic.NewClient()

  	domain, err := client.Beta.Organization.ClaudeTag.Bundles.Domains.New(
  		context.Background(),
  		"capp_011CZkZjLP1cWxj5EtMmdgbq",
  		anthropic.BetaOrganizationClaudeTagBundleDomainNewParams{
  			Match: anthropic.BetaClaudeTagBundleDomainMatchParam{
  				Hosts: []string{"uploads.example.com"},
  			},
  			Action: anthropic.BetaClaudeTagBundleDomainActionUnionParam{
  				OfBlock: &anthropic.BetaClaudeTagBundleDomainBlockParam{},
  			},
  		},
  	)
  	if err != nil {
  		log.Fatal(err)
  	}

  	fmt.Println(domain.ID)
  }
  ```

  ```java Java
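  import com.anthropic.client.AnthropicClient;
  import com.anthropic.client.okhttp.AnthropicOkHttpClient;
  import com.anthropic.models.beta.organization.claudetag.bundles.domains.BetaClaudeTagBundleDomainBlock;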
  import com.anthropic.models.beta.organization.claudetag.bundles.domains.BetaClaudeTagBundleDomainMatchParam;
  import com.anthropic.models.beta.organization.claudetag.bundles.domains.DomainCreateParams;

  void main() {
      AnthropicClient client = AnthropicOkHttpClient.fromEnv();

      var match = BetaClaudeTagBundleDomainMatchParam.builder()
          .addHost("uploads.example.com")
          .build();
      var params = DomainCreateParams.builder()
          .match(match)
          .action(BetaClaudeTagBundleDomainBlock.builder().build())
          .build();
      var domain = client.beta().organization().claudeTag().bundles().domains()
          .create("capp_011CZkZjLP1cWxj5EtMmdgbq", params);

      IO.println(domain.id());
  }
  ```

  ```php PHP
  <?php

  require_once __DIR__ . '/vendor/autoload.php';

  use Anthropic\Client;

  $client = new Client();

  $domain = $client->beta->organization->claudeTag->bundles->domains->create(
      bundleID: 'capp_011CZkZjLP1cWxj5EtMmdgbq',
      match: ['hosts' => ['uploads.example.com']],
      action: ['type' => 'block'],
  );

  echo "{$domain->id}\n";
  ```

  ```ruby Ruby
  require "anthropic"

  client = Anthropic::Client.new

  bundle_id = "capp_011CZkZjLP1cWxj5EtMmdgbq"
  domain = client.beta.organization.claude_tag.bundles.domains.create(
    bundle_id,
    match: { hosts: ["uploads.example.com"] },
    action: { type: :block }
  )

  puts domain.id
  ```

  ```rust Rust
  use anthropic::{
      Client,
      types::beta::organization::claude_tag::bundles::domains::{
          BetaClaudeTagBundleDomainAction, BetaClaudeTagBundleDomainMatchParam, DomainCreateParams,
      },
  };

  #[tokio::main]
  async fn main() -> anthropic::Result<()> {
      let client = Client::from_env()?;

      let params = DomainCreateParams::builder()
          .bundle_id("capp_011CZkZjLP1cWxj5EtMmdgbq")
          .request_match(BetaClaudeTagBundleDomainMatchParam::new([
              "uploads.example.com",
          ]))
          .action(BetaClaudeTagBundleDomainAction::block())
          .build();
      let domain = client
          .beta()
          .organization()
          .claude_tag()
          .bundles()
          .domains()
          .create(params)
          .await?;

      println!("{}", domain.id);
      Ok(())
  }
  ```
</CodeGroup>

A channel’s Bundle can allow a host that its workspace’s Bundle blocks, so check every Bundle to [keep a host blocked everywhere](https://platform.claude.com/docs/en/manage-claude/claude-tag-api/domain-rules#blocked-everywhere).
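
One way to start that check is to scan each Bundle’s entries for allow entries that name the host. This minimal sketch works on entries in the response shape. The `find_allow_entries` helper and the sample IDs are hypothetical. It compares exact host names only, so it misses wildcard hosts and hosts that credentials allow.

```python
def find_allow_entries(host, entries_by_bundle):
    """Hypothetical helper: list (bundle ID, entry ID) pairs that allow the exact host."""
    return [
        (bundle_id, entry["id"])
        for bundle_id, entries in entries_by_bundle.items()
        for entry in entries
        if entry["action"]["type"] == "allow" and host in entry["match"]["hosts"]
    ]


# Hypothetical IDs, trimmed to the fields that the check reads.
entries_by_bundle = {
    "workspace-bundle": [
        {"id": "entry-1", "match": {"hosts": ["uploads.example.com"]}, "action": {"type": "block"}},
    ],
    "channel-bundle": [
        {"id": "entry-2", "match": {"hosts": ["uploads.example.com"]}, "action": {"type": "allow"}},
        {"id": "entry-3", "match": {"hosts": ["status.example.com"]}, "action": {"type": "allow"}},
    ],
}

print(find_allow_entries("uploads.example.com", entries_by_bundle))
# [('channel-bundle', 'entry-2')]
```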

[Blocking only part of a host](https://platform.claude.com/docs/en/manage-claude/claude-tag-api/domain-rules#block-side-effects) is less dependable and can break some tools.

## Read a Bundle’s domain entries

List the entries to audit them or to find an entry’s ID:

<CodeGroup>
  ```bash cURL
  curl "https://api.anthropic.com/v1/organizations/claude_tag/bundles/capp_011CZkZjLP1cWxj5EtMmdgbq/domains" \
    -H "x-api-key: $ANTHROPIC_API_KEY" \
    -H "anthropic-version: 2026-10-21" \
    -H "anthropic-beta: experimental-claude-tag-2026-10-21"
  ```

  ```bash CLI
  ant beta:organization:claude-tag:bundles:domains list \
    --bundle-id capp_011CZkZjLP1cWxj5EtMmdgbq
  ```

  ```python Python
  import anthropic

  client = anthropic.Anthropic()

  domains = client.beta.organization.claude_tag.bundles.domains.list(
      "capp_011CZkZjLP1cWxj5EtMmdgbq"
  )

  # Automatically fetches more pages as needed.
  for domain in domains:
      print(domain.id, domain.match.hosts)
  ```

  ```typescript TypeScript
  import Anthropic from "@anthropic-ai/sdk";

  const client = new Anthropic();

  const domains = await client.beta.organization.claudeTag.bundles.domains.list(
    "capp_011CZkZjLP1cWxj5EtMmdgbq"
  );

  for await (const domain of domains) {
    console.log(domain.id, domain.match.hosts);
  }
  ```

  ```csharp C#
  using Anthropic;

  AnthropicClient client = new();

  var page = await client.Beta.Organization.ClaudeTag.Bundles.Domains.List(
      "capp_011CZkZjLP1cWxj5EtMmdgbq"
  );

  await foreach (var domain in page.Paginate())
  {
      Console.WriteLine($"{domain.ID} {string.Join(", ", domain.Match.Hosts)}");
  }
  ```

  ```go Go
  package main

  import (
  	"context"
  	"fmt"
  	"log"

  	"github.com/anthropics/anthropic-sdk-go/v2"
  )

  func main() {
  	client := anthropic.NewClient()

  	domains := client.Beta.Organization.ClaudeTag.Bundles.Domains.ListAutoPaging(
  		context.Background(),
  		"capp_011CZkZjLP1cWxj5EtMmdgbq",
  		anthropic.BetaOrganizationClaudeTagBundleDomainListParams{},
  	)

  	// Automatically fetches more pages as needed.
  	for domains.Next() {
  		domain := domains.Current()
  		fmt.Println(domain.ID, domain.Match.Hosts)
  	}
  	if err := domains.Err(); err != nil {
  		log.Fatal(err)
  	}
  }
  ```

  ```java Java
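  import com.anthropic.client.AnthropicClient;
  import com.anthropic.client.okhttp.AnthropicOkHttpClient;

  void main() {
      AnthropicClient client = AnthropicOkHttpClient.fromEnv();

      var domains = client.beta().organization().claudeTag().bundles().domains()
          .list("capp_011CZkZjLP1cWxj5EtMmdgbq");

      // Automatically fetches more pages as needed.
      for (var domain : domains.autoPager()) {
          IO.println(domain.id() + " " + domain.match().hosts());
      }
  }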
  ```

  ```php PHP
  <?php

  require_once __DIR__ . '/vendor/autoload.php';

  use Anthropic\Client;

  $client = new Client();

  $domains = $client->beta->organization->claudeTag->bundles->domains->list(
      bundleID: 'capp_011CZkZjLP1cWxj5EtMmdgbq',
  );

  // Automatically fetches more pages as needed.
  foreach ($domains->pagingEachItem() as $domain) {
      echo "{$domain->id} " . json_encode($domain->match->hosts) . "\n";
  }
  ```

  ```ruby Ruby
  require "anthropic"

  client = Anthropic::Client.new

  bundle_id = "capp_011CZkZjLP1cWxj5EtMmdgbq"
  page = client.beta.organization.claude_tag.bundles.domains.list(bundle_id)

  page.auto_paging_each do |domain|
    puts "#{domain.id} #{domain.match.hosts}"
  end
  ```

  ```rust Rust
  let client = Client::from_env()?;

  let params = DomainListParams::new("capp_011CZkZjLP1cWxj5EtMmdgbq");
  let mut domains = client
      .beta()
      .organization()
      .claude_tag()
      .bundles()
      .domains()
      .list(params)
      .auto_pager();

  // Automatically fetches more pages as needed.
  while let Some(domain) = domains.try_next().await? {
      println!("{} {}", domain.id, domain.request_match.hosts.join(", "));
  }
  ```
</CodeGroup>

The response is a [paginated list](https://platform.claude.com/docs/en/manage-claude/claude-tag-api/rules-and-limits#pagination), newest first. It includes entries added in claude.ai. Some can be [read-only entries](https://platform.claude.com/docs/en/manage-claude/claude-tag-api/domain-rules#read-only), which the API can’t update or delete.

The list leaves out hosts that credentials allow, so also [read the Bundle’s credentials](https://platform.claude.com/docs/en/manage-claude/claude-tag-api/credentials#read).
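
For an audit, it can help to group the listed entries by action and flag the read-only ones. This minimal sketch reads entries in the response shape. The `summarize` helper and the sample IDs are hypothetical, and the result covers domain entries only, not credentials.

```python
def summarize(entries):
    """Hypothetical helper: collect allowed hosts, blocked hosts, and read-only entry IDs."""
    hosts = {"allow": set(), "block": set()}
    read_only = []
    for entry in entries:
        hosts[entry["action"]["type"]].update(entry["match"]["hosts"])
        if entry["read_only"]:
            # The API can't update or delete these entries.
            read_only.append(entry["id"])
    return {
        "allowed": sorted(hosts["allow"]),
        "blocked": sorted(hosts["block"]),
        "read_only": read_only,
    }


# Hypothetical IDs, trimmed to the fields that the summary reads.
entries = [
    {"id": "entry-1", "match": {"hosts": ["status.example.com"]},
     "action": {"type": "allow"}, "read_only": False},
    {"id": "entry-2", "match": {"hosts": ["uploads.example.com"]},
     "action": {"type": "block"}, "read_only": True},
]

print(summarize(entries))
```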

To read one entry, send its ID:

<CodeGroup>
  ```bash cURL
  curl "https://api.anthropic.com/v1/organizations/claude_tag/bundles/capp_011CZkZjLP1cWxj5EtMmdgbq/domains/apr_01Tk7mWb4XcQ9dF2yLs8Vn3e" \
    -H "x-api-key: $ANTHROPIC_API_KEY" \
    -H "anthropic-version: 2026-10-21" \
    -H "anthropic-beta: experimental-claude-tag-2026-10-21"
  ```

  ```bash CLI
  ant beta:organization:claude-tag:bundles:domains retrieve \
    --bundle-id capp_011CZkZjLP1cWxj5EtMmdgbq \
    --domain-id apr_01Tk7mWb4XcQ9dF2yLs8Vn3e
  ```

  ```python Python
  import anthropic

  client = anthropic.Anthropic()

  domain = client.beta.organization.claude_tag.bundles.domains.retrieve(
      "apr_01Tk7mWb4XcQ9dF2yLs8Vn3e",
      bundle_id="capp_011CZkZjLP1cWxj5EtMmdgbq",
  )

  print(domain.match.hosts)
  ```

  ```typescript TypeScript
  import Anthropic from "@anthropic-ai/sdk";

  const client = new Anthropic();

  const domain = await client.beta.organization.claudeTag.bundles.domains.retrieve(
    "apr_01Tk7mWb4XcQ9dF2yLs8Vn3e",
    { bundle_id: "capp_011CZkZjLP1cWxj5EtMmdgbq" }
  );

  console.log(domain.match.hosts);
  ```

  ```csharp C#
  using Anthropic;

  AnthropicClient client = new();

  var domain = await client.Beta.Organization.ClaudeTag.Bundles.Domains.Retrieve(
      "apr_01Tk7mWb4XcQ9dF2yLs8Vn3e",
      new() { BundleID = "capp_011CZkZjLP1cWxj5EtMmdgbq" }
  );

  Console.WriteLine(string.Join(", ", domain.Match.Hosts));
  ```

  ```go Go
  package main

  import (
  	"context"
  	"fmt"
  	"log"

  	"github.com/anthropics/anthropic-sdk-go/v2"
  )

  func main() {
  	client := anthropic.NewClient()

  	domain, err := client.Beta.Organization.ClaudeTag.Bundles.Domains.Get(
  		context.Background(),
  		"apr_01Tk7mWb4XcQ9dF2yLs8Vn3e",
  		anthropic.BetaOrganizationClaudeTagBundleDomainGetParams{
  			BundleID: "capp_011CZkZjLP1cWxj5EtMmdgbq",
  		},
  	)
  	if err != nil {
  		log.Fatal(err)
  	}

  	fmt.Println(domain.Match.Hosts)
  }
  ```

  ```java Java
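  import com.anthropic.client.AnthropicClient;
  import com.anthropic.client.okhttp.AnthropicOkHttpClient;
  import com.anthropic.models.beta.organization.claudetag.bundles.domains.DomainRetrieveParams;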

  void main() {
      AnthropicClient client = AnthropicOkHttpClient.fromEnv();

      var params = DomainRetrieveParams.builder()
          .bundleId("capp_011CZkZjLP1cWxj5EtMmdgbq")
          .build();
      var domain = client.beta().organization().claudeTag().bundles().domains()
          .retrieve("apr_01Tk7mWb4XcQ9dF2yLs8Vn3e", params);

      IO.println(domain.match().hosts());
  }
  ```

  ```php PHP
  <?php

  require_once __DIR__ . '/vendor/autoload.php';

  use Anthropic\Client;

  $client = new Client();

  $domain = $client->beta->organization->claudeTag->bundles->domains->retrieve(
      domainID: 'apr_01Tk7mWb4XcQ9dF2yLs8Vn3e',
      bundleID: 'capp_011CZkZjLP1cWxj5EtMmdgbq',
  );

  echo json_encode($domain->match->hosts) . "\n";
  ```

  ```ruby Ruby
  require "anthropic"

  client = Anthropic::Client.new

  bundle_id = "capp_011CZkZjLP1cWxj5EtMmdgbq"
  domain_id = "apr_01Tk7mWb4XcQ9dF2yLs8Vn3e"
  domain = client.beta.organization.claude_tag.bundles.domains.retrieve(
    domain_id,
    bundle_id: bundle_id
  )

  puts domain.match.hosts
  ```

  ```rust Rust
  let client = Client::from_env()?;

  let params = DomainRetrieveParams::builder()
      .bundle_id("capp_011CZkZjLP1cWxj5EtMmdgbq")
      .domain_id("apr_01Tk7mWb4XcQ9dF2yLs8Vn3e")
      .build();
  let domain = client
      .beta()
      .organization()
      .claude_tag()
      .bundles()
      .domains()
      .retrieve(params)
      .await?;

  println!("{}", domain.request_match.hosts.join(", "));
  ```
</CodeGroup>

## Update a domain entry

Update an entry to change which requests it matches. Fields that you leave out keep their values, and each list that you send replaces the stored list. This request keeps the hosts and adds `POST` by sending the three existing methods along with it:

<CodeGroup>
  ```bash cURL
  curl -X POST "https://api.anthropic.com/v1/organizations/claude_tag/bundles/capp_011CZkZjLP1cWxj5EtMmdgbq/domains/apr_01Tk7mWb4XcQ9dF2yLs8Vn3e" \
    -H "content-type: application/json" \
    -H "x-api-key: $ANTHROPIC_API_KEY" \
    -H "anthropic-version: 2026-10-21" \
    -H "anthropic-beta: experimental-claude-tag-2026-10-21" \
    -d '{"match": {"methods": ["GET", "HEAD", "OPTIONS", "POST"]}}'
  ```

  ```bash CLI
  ant beta:organization:claude-tag:bundles:domains update \
    --bundle-id capp_011CZkZjLP1cWxj5EtMmdgbq \
    --domain-id apr_01Tk7mWb4XcQ9dF2yLs8Vn3e \
    --match '{methods: [GET, HEAD, OPTIONS, POST]}'
  ```

  ```python Python
  import anthropic

  client = anthropic.Anthropic()

  domain = client.beta.organization.claude_tag.bundles.domains.update(
      "apr_01Tk7mWb4XcQ9dF2yLs8Vn3e",
      bundle_id="capp_011CZkZjLP1cWxj5EtMmdgbq",
      match={"methods": ["GET", "HEAD", "OPTIONS", "POST"]},
  )

  print(domain.match.methods)
  ```

  ```typescript TypeScript
  import Anthropic from "@anthropic-ai/sdk";

  const client = new Anthropic();

  const domain = await client.beta.organization.claudeTag.bundles.domains.update(
    "apr_01Tk7mWb4XcQ9dF2yLs8Vn3e",
    {
      bundle_id: "capp_011CZkZjLP1cWxj5EtMmdgbq",
      match: { methods: ["GET", "HEAD", "OPTIONS", "POST"] }
    }
  );

  console.log(domain.match.methods);
  ```

  ```csharp C#
  using Anthropic;
  using Anthropic.Models.Beta.Organization.ClaudeTag.Bundles.Domains;

  AnthropicClient client = new();

  var domain = await client.Beta.Organization.ClaudeTag.Bundles.Domains.Update(
      "apr_01Tk7mWb4XcQ9dF2yLs8Vn3e",
      new()
      {
          BundleID = "capp_011CZkZjLP1cWxj5EtMmdgbq",
          Match = new()
          {
              Methods =
              [
                  BetaClaudeTagBundleDomainMethod.Get,
                  BetaClaudeTagBundleDomainMethod.Head,
                  BetaClaudeTagBundleDomainMethod.Options,
                  BetaClaudeTagBundleDomainMethod.Post,
              ],
          },
      }
  );

  Console.WriteLine(string.Join(", ", domain.Match.Methods ?? []));
  ```

  ```go Go
  package main

  import (
  	"context"
  	"fmt"
  	"log"

  	"github.com/anthropics/anthropic-sdk-go/v2"
  )

  func main() {
  	client := anthropic.NewClient()

  	domain, err := client.Beta.Organization.ClaudeTag.Bundles.Domains.Update(
  		context.Background(),
  		"apr_01Tk7mWb4XcQ9dF2yLs8Vn3e",
  		anthropic.BetaOrganizationClaudeTagBundleDomainUpdateParams{
  			BundleID: "capp_011CZkZjLP1cWxj5EtMmdgbq",
  			Match: anthropic.BetaClaudeTagBundleDomainMatchUpdateParam{
  				Methods: []anthropic.BetaClaudeTagBundleDomainMethod{
  					anthropic.BetaClaudeTagBundleDomainMethodGet,
  					anthropic.BetaClaudeTagBundleDomainMethodHead,
  					anthropic.BetaClaudeTagBundleDomainMethodOptions,
  					anthropic.BetaClaudeTagBundleDomainMethodPost,
  				},
  			},
  		},
  	)
  	if err != nil {
  		log.Fatal(err)
  	}

  	fmt.Println(domain.Match.Methods)
  }
  ```

  ```java Java
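  import com.anthropic.client.AnthropicClient;
  import com.anthropic.client.okhttp.AnthropicOkHttpClient;
  import com.anthropic.models.beta.organization.claudetag.bundles.domains.BetaClaudeTagBundleDomainMatchUpdate;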
  import com.anthropic.models.beta.organization.claudetag.bundles.domains.BetaClaudeTagBundleDomainMethod;
  import com.anthropic.models.beta.organization.claudetag.bundles.domains.DomainUpdateParams;

  void main() {
      AnthropicClient client = AnthropicOkHttpClient.fromEnv();

      var match = BetaClaudeTagBundleDomainMatchUpdate.builder()
          .methods(List.of(
              BetaClaudeTagBundleDomainMethod.GET,
              BetaClaudeTagBundleDomainMethod.HEAD,
              BetaClaudeTagBundleDomainMethod.OPTIONS,
              BetaClaudeTagBundleDomainMethod.POST))
          .build();
      var params = DomainUpdateParams.builder()
          .bundleId("capp_011CZkZjLP1cWxj5EtMmdgbq")
          .match(match)
          .build();
      var domain = client.beta().organization().claudeTag().bundles().domains()
          .update("apr_01Tk7mWb4XcQ9dF2yLs8Vn3e", params);

      IO.println(domain.match().methods().orElse(null));
  }
  ```

  ```php PHP
  <?php

  require_once __DIR__ . '/vendor/autoload.php';

  use Anthropic\Client;

  $client = new Client();

  $domain = $client->beta->organization->claudeTag->bundles->domains->update(
      domainID: 'apr_01Tk7mWb4XcQ9dF2yLs8Vn3e',
      bundleID: 'capp_011CZkZjLP1cWxj5EtMmdgbq',
      match: ['methods' => ['GET', 'HEAD', 'OPTIONS', 'POST']],
  );

  echo json_encode($domain->match->methods) . "\n";
  ```

  ```ruby Ruby
  require "anthropic"

  client = Anthropic::Client.new

  bundle_id = "capp_011CZkZjLP1cWxj5EtMmdgbq"
  domain_id = "apr_01Tk7mWb4XcQ9dF2yLs8Vn3e"
  domain = client.beta.organization.claude_tag.bundles.domains.update(
    domain_id,
    bundle_id: bundle_id,
    match: { http_methods: [:GET, :HEAD, :OPTIONS, :POST] }
  )

  puts domain.match.http_methods
  ```

  ```rust Rust
  use anthropic::{
      Client,
      types::beta::organization::claude_tag::bundles::domains::{
          BetaClaudeTagBundleDomainMatchUpdate, BetaClaudeTagBundleDomainMethod, DomainUpdateParams,
      },
  };

  #[tokio::main]
  async fn main() -> anthropic::Result<()> {
      let client = Client::from_env()?;

      let methods = [
          BetaClaudeTagBundleDomainMethod::Get,
          BetaClaudeTagBundleDomainMethod::Head,
          BetaClaudeTagBundleDomainMethod::Options,
          BetaClaudeTagBundleDomainMethod::Post,
      ];
      let params = DomainUpdateParams::builder()
          .bundle_id("capp_011CZkZjLP1cWxj5EtMmdgbq")
          .domain_id("apr_01Tk7mWb4XcQ9dF2yLs8Vn3e")
          .request_match(BetaClaudeTagBundleDomainMatchUpdate::new().methods(methods))
          .build();
      let domain = client
          .beta()
          .organization()
          .claude_tag()
          .bundles()
          .domains()
          .update(params)
          .await?;

      for method in domain.request_match.methods.iter().flatten() {
          println!("{method}");
      }
      Ok(())
  }
  ```
</CodeGroup>

The entry keeps its ID. [Switching between allow and block](https://platform.claude.com/docs/en/manage-claude/claude-tag-api/domain-rules#updates) requires more fields.
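
Because a list that you send replaces the stored list, sending only `["POST"]` would drop the other methods. This minimal sketch reads the stored list and builds an update body that adds one method. The `add_method_update` helper is hypothetical, and it assumes that a `null` `methods` value means the entry already matches every method.

```python
def add_method_update(entry, method):
    """Hypothetical helper: return an update body that adds a method, or None if unneeded."""
    stored = entry["match"]["methods"]
    # Assumption: None (JSON null) means the entry matches every method.
    if stored is None or method in stored:
        return None
    # Send the full list, because it replaces the stored list.
    # Leave out hosts and ports so that they keep their values.
    return {"match": {"methods": [*stored, method]}}


entry = {"match": {"hosts": ["status.example.com"], "methods": ["GET", "HEAD", "OPTIONS"]}}

print(add_method_update(entry, "POST"))
# {'match': {'methods': ['GET', 'HEAD', 'OPTIONS', 'POST']}}
```

Read the entry right before you update it, so that you don’t overwrite a change that someone else made in the meantime.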

## Delete a domain entry

After you delete an entry, the remaining entries, credentials, and environment determine whether Claude can reach its hosts.
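
To estimate the effect before you delete, you can compare which methods get through with and without the entry. This sketch is a simplified model, not Agent Proxy’s logic: it treats all entries as one level, matches exact hosts and methods only, and assumes that a `null` `methods` value matches every method. The helper names, the `METHODS` list, and the entry ID are hypothetical.

```python
# Hypothetical set of methods to compare.
METHODS = ("GET", "HEAD", "OPTIONS", "POST", "PUT", "PATCH", "DELETE")


def reachable(host, method, entries, environment_allows):
    named = [e for e in entries if host in e["match"]["hosts"]]
    # Assumption: None (JSON null) matches every method.
    matched = {
        e["action"]["type"]
        for e in named
        if e["match"]["methods"] is None or method in e["match"]["methods"]
    }
    if matched:
        return "block" not in matched  # A block entry wins.
    if any(e["action"]["type"] == "allow" for e in named):
        return False  # A method-limited allow entry refuses unmatched methods.
    return environment_allows


def newly_allowed(entry_id, host, entries, environment_allows):
    """List methods that are refused now but would get through after the deletion."""
    remaining = [e for e in entries if e["id"] != entry_id]
    return [
        m
        for m in METHODS
        if reachable(host, m, remaining, environment_allows)
        and not reachable(host, m, entries, environment_allows)
    ]


entries = [{
    "id": "entry-1",
    "match": {"hosts": ["status.example.com"], "methods": ["GET", "HEAD", "OPTIONS"]},
    "action": {"type": "allow"},
}]

print(newly_allowed("entry-1", "status.example.com", entries, True))
# ['POST', 'PUT', 'PATCH', 'DELETE']
```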

<Warning>
  Deleting an allow entry or a block entry can widen Claude’s access, because the environment might allow requests that the entry stopped.
</Warning>

Send the entry’s ID:

<CodeGroup>
  ```bash cURL
  curl -X DELETE "https://api.anthropic.com/v1/organizations/claude_tag/bundles/capp_011CZkZjLP1cWxj5EtMmdgbq/domains/apr_01Tk7mWb4XcQ9dF2yLs8Vn3e" \
    -H "x-api-key: $ANTHROPIC_API_KEY" \
    -H "anthropic-version: 2026-10-21" \
    -H "anthropic-beta: experimental-claude-tag-2026-10-21"
  ```

  ```bash CLI
  ant beta:organization:claude-tag:bundles:domains delete \
    --bundle-id capp_011CZkZjLP1cWxj5EtMmdgbq \
    --domain-id apr_01Tk7mWb4XcQ9dF2yLs8Vn3e
  ```

  ```python Python
  import anthropic

  client = anthropic.Anthropic()

  deleted = client.beta.organization.claude_tag.bundles.domains.delete(
      "apr_01Tk7mWb4XcQ9dF2yLs8Vn3e",
      bundle_id="capp_011CZkZjLP1cWxj5EtMmdgbq",
  )

  print(deleted.bundle_domain_id)
  ```

  ```typescript TypeScript
  import Anthropic from "@anthropic-ai/sdk";

  const client = new Anthropic();

  const deleted = await client.beta.organization.claudeTag.bundles.domains.delete(
    "apr_01Tk7mWb4XcQ9dF2yLs8Vn3e",
    { bundle_id: "capp_011CZkZjLP1cWxj5EtMmdgbq" }
  );

  console.log(deleted.bundle_domain_id);
  ```

  ```csharp C#
  using Anthropic;

  AnthropicClient client = new();

  var deleted = await client.Beta.Organization.ClaudeTag.Bundles.Domains.Delete(
      "apr_01Tk7mWb4XcQ9dF2yLs8Vn3e",
      new() { BundleID = "capp_011CZkZjLP1cWxj5EtMmdgbq" }
  );

  Console.WriteLine(deleted.BundleDomainID);
  ```

  ```go Go
  package main

  import (
  	"context"
  	"fmt"
  	"log"

  	"github.com/anthropics/anthropic-sdk-go/v2"
  )

  func main() {
  	client := anthropic.NewClient()

  	deleted, err := client.Beta.Organization.ClaudeTag.Bundles.Domains.Delete(
  		context.Background(),
  		"apr_01Tk7mWb4XcQ9dF2yLs8Vn3e",
  		anthropic.BetaOrganizationClaudeTagBundleDomainDeleteParams{
  			BundleID: "capp_011CZkZjLP1cWxj5EtMmdgbq",
  		},
  	)
  	if err != nil {
  		log.Fatal(err)
  	}

  	fmt.Println(deleted.BundleDomainID)
  }
  ```

  ```java Java
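  import com.anthropic.client.AnthropicClient;
  import com.anthropic.client.okhttp.AnthropicOkHttpClient;
  import com.anthropic.models.beta.organization.claudetag.bundles.domains.DomainDeleteParams;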

  void main() {
      AnthropicClient client = AnthropicOkHttpClient.fromEnv();

      var params = DomainDeleteParams.builder()
          .bundleId("capp_011CZkZjLP1cWxj5EtMmdgbq")
          .build();
      var deleted = client.beta().organization().claudeTag().bundles().domains()
          .delete("apr_01Tk7mWb4XcQ9dF2yLs8Vn3e", params);

      IO.println(deleted.bundleDomainId());
  }
  ```

  ```php PHP
  <?php

  require_once __DIR__ . '/vendor/autoload.php';

  use Anthropic\Client;

  $client = new Client();

  $deleted = $client->beta->organization->claudeTag->bundles->domains->delete(
      domainID: 'apr_01Tk7mWb4XcQ9dF2yLs8Vn3e',
      bundleID: 'capp_011CZkZjLP1cWxj5EtMmdgbq',
  );

  echo "{$deleted->bundleDomainID}\n";
  ```

  ```ruby Ruby
  require "anthropic"

  client = Anthropic::Client.new

  bundle_id = "capp_011CZkZjLP1cWxj5EtMmdgbq"
  domain_id = "apr_01Tk7mWb4XcQ9dF2yLs8Vn3e"
  deleted = client.beta.organization.claude_tag.bundles.domains.delete(
    domain_id,
    bundle_id: bundle_id
  )

  puts deleted.bundle_domain_id
  ```

  ```rust Rust
  let client = Client::from_env()?;

  let params = DomainDeleteParams::builder()
      .bundle_id("capp_011CZkZjLP1cWxj5EtMmdgbq")
      .domain_id("apr_01Tk7mWb4XcQ9dF2yLs8Vn3e")
      .build();
  let deleted = client
      .beta()
      .organization()
      .claude_tag()
      .bundles()
      .domains()
      .delete(params)
      .await?;

  println!("{}", deleted.bundle_domain_id);
  ```
</CodeGroup>

The response confirms the deletion:

```json Response
{
  "type": "bundle_domain_deleted",
  "bundle_domain_id": "apr_01Tk7mWb4XcQ9dF2yLs8Vn3e"
}
```

## Considerations

Plan for the following:

* **The API can widen Claude’s network access:** An Enterprise Admin API key with the `write:claude_tag` scope can allow hosts and delete any block entry that isn’t read-only, regardless of who added it. Limit who holds such a key.
* **A block entry can prevent new credentials:** If any of your Bundles blocks a host on port 443, adding a credential for that host returns [`credential_host_restricted`](https://platform.claude.com/docs/en/manage-claude/claude-tag-api/troubleshooting#credential-host-restricted). Existing credentials follow the order of precedence.
* **Entries need Agent Proxy:** A [self-hosted environment](https://platform.claude.com/docs/en/manage-claude/claude-tag-api/domain-rules#self-hosted) might bypass Agent Proxy, and with it your entries.
* **Changes affect work in progress:** Changes to entries reach existing and new Slack threads within about a minute.
* **Some organizations can’t add or update entries:** [Organizations with restricted changes](https://platform.claude.com/docs/en/manage-claude/claude-tag-api/bundle-rules-and-limits#restricted-organizations) include those that store data outside the US.
* **Some Bundles change only in claude.ai:** [Bundles that the API can’t change](https://platform.claude.com/docs/en/manage-claude/claude-tag-api/bundle-rules-and-limits#claude-ai-only) include the one that an [on-call setup](https://claude.com/docs/claude-tag/admins/setup-oncall) attaches.
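
To anticipate a `credential_host_restricted` error, you can look for a block entry on port 443 before you add a credential. This minimal sketch expects the entries from all of your Bundles in the response shape. The `blocked_on_443` helper is hypothetical, it compares exact host names only, and it assumes that a `null` `ports` value means the entry matches every port.

```python
def blocked_on_443(host, entries):
    """Hypothetical helper: report whether any block entry covers the host on port 443."""
    for entry in entries:
        match = entry["match"]
        if entry["action"]["type"] != "block" or host not in match["hosts"]:
            continue
        # Assumption: None (JSON null) matches every port, including 443.
        if match["ports"] is None or 443 in match["ports"]:
            return True
    return False


# Sample entries, trimmed to the fields that the check reads. Port 8443 is hypothetical.
all_entries = [
    {"match": {"hosts": ["uploads.example.com"], "ports": None}, "action": {"type": "block"}},
    {"match": {"hosts": ["status.example.com"], "ports": [8443]}, "action": {"type": "block"}},
]

print(blocked_on_443("uploads.example.com", all_entries))  # True
print(blocked_on_443("status.example.com", all_entries))   # False
```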

## Reference

<CardGroup cols={2}>
  <Card title="Claude Tag domain fields and rules" icon="list" href="https://platform.claude.com/docs/en/manage-claude/claude-tag-api/domain-rules">
    Look up endpoints, match fields, the order of precedence, and limits
  </Card>

  <Card title="Claude Tag Activity Feed events" icon="clock" href="https://platform.claude.com/docs/en/manage-claude/claude-tag-api/activity-feed-events">
    Look up the events that a domain change records
  </Card>
</CardGroup>