---
title: Claude Tag read-only mode
url: https://platform.claude.com/docs/en/manage-claude/claude-tag-api/read-only-mode
description: Stop most manual changes in claude.ai and Slack so your pipeline is the main source of settings.
featureMetadata:
  status: beta
  betaHeader: experimental-claude-tag-2026-10-21
---

> **Beta:** The Claude Tag API is available to Claude Enterprise organizations only.

Read-only mode is an organization setting that limits manual changes to Claude Tag in claude.ai and Slack. It helps keep Claude behaving the way your pipeline configured it. Your pipeline is the set of scripts or the [Terraform configuration](https://platform.claude.com/docs/en/manage-claude/claude-tag-api/terraform) that calls the [Claude Tag API](https://platform.claude.com/docs/en/manage-claude/claude-tag-api).

## When to use read-only mode

Use read-only mode when you:

* Want changes to Claude’s settings to go through your pipeline
* Find that manual changes undo what your pipeline set

## How read-only mode works

Suppose your pipeline turns Claude off in a channel, and a person then turns Claude on in claude.ai. While read-only mode is off, the person’s change stands until your pipeline sets the value again. While the mode is on, claude.ai refuses the change.
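
The following minimal sketch plays out this scenario with the mode off and then on. It’s a local model, not a call to the Claude Tag API: `Channel`, `ChangeRefused`, `run_scenario`, and the method names are hypothetical, and the starting state (Claude on) is an assumption.

```python
class ChangeRefused(Exception):
    """Hypothetical stand-in for claude.ai refusing a manual change."""


class Channel:
    """Hypothetical local model of one channel, not a Claude Tag API object."""

    def __init__(self, read_only_mode: bool) -> None:
        # The mode is an organization setting; it's copied here for simplicity.
        self.read_only_mode = read_only_mode
        self.claude_on = True  # Assumed starting state.

    def set_from_pipeline(self, claude_on: bool) -> None:
        # The pipeline's change applies whether the mode is on or off.
        self.claude_on = claude_on

    def set_in_claude_ai(self, claude_on: bool) -> None:
        # A person's change applies only while the mode is off.
        if self.read_only_mode:
            raise ChangeRefused("read-only mode is on")
        self.claude_on = claude_on


def run_scenario(read_only_mode: bool) -> bool:
    """Return whether Claude ends up on in the channel."""
    channel = Channel(read_only_mode)
    channel.set_from_pipeline(False)  # The pipeline turns Claude off.
    try:
        channel.set_in_claude_ai(True)  # A person tries to turn Claude on.
    except ChangeRefused:
        pass  # The refused change leaves the pipeline's value in place.
    return channel.claude_on


print(run_scenario(read_only_mode=False))  # True: the person's change stands
print(run_scenario(read_only_mode=True))  # False: the pipeline's value stays
```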

While read-only mode is on, claude.ai and Slack refuse these kinds of changes from any person, even an organization owner:

* Turning Claude on or off
* Changing other [setting values](https://platform.claude.com/docs/en/manage-claude/claude-tag-api/setting-values#settings), such as instructions and the model
* Attaching and detaching [Claude Tag Bundles](https://platform.claude.com/docs/en/manage-claude/claude-tag-api/bundles), which give Claude access to resources such as repositories
* Setting up or removing a channel in claude.ai’s administrative settings
* Disconnecting a Slack workspace in claude.ai

[Claude Tag read-only mode rules](https://platform.claude.com/docs/en/manage-claude/claude-tag-api/read-only-mode-rules) lists the exceptions. For example, people can still edit what a Bundle holds.

Every API endpoint responds the same way whether read-only mode is on or off.
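
These rules come down to three questions: whether the mode is on, who makes the change, and what kind of change it is. The following is a simplified sketch of that decision. The change labels, actor labels, and `refused_by_mode` are hypothetical names, and the sketch leaves out every exception except editing what a Bundle holds.

```python
# Hypothetical labels for the kinds of manual change the mode refuses.
REFUSED_MANUAL_CHANGES = frozenset({
    "turn_claude_on_or_off",
    "change_setting_value",
    "attach_or_detach_bundle",
    "set_up_or_remove_channel",
    "disconnect_slack_workspace",
})


def refused_by_mode(change: str, actor: str, read_only_mode: bool) -> bool:
    """Return whether read-only mode refuses the change.

    `actor` is one of the hypothetical labels "member", "owner", or "api".
    """
    if not read_only_mode:
        return False  # With the mode off, it refuses nothing.
    if actor == "api":
        return False  # The mode doesn't change how the API responds.
    # Owners get no exemption, so "member" and "owner" take the same path.
    return change in REFUSED_MANUAL_CHANGES


print(refused_by_mode("change_setting_value", "owner", True))  # True
print(refused_by_mode("change_setting_value", "api", True))  # False
print(refused_by_mode("edit_bundle_contents", "member", True))  # False
```

A `False` result means only that read-only mode doesn’t refuse the change. It doesn’t mean the API has an endpoint for that change.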

## Turn on read-only mode

Ask an organization owner to turn on **API / Terraform read-only mode** in claude.ai. It’s on the [**Advanced** tab of Claude Tag’s **Slack** page](https://claude.ai/admin-settings/claude-tag/channels/slack?scopeTab=advanced). Despite its label, the mode limits people, not the API or Terraform.

No endpoint reads or changes the mode, so an owner must use the same tab to check it or turn it off.

## Considerations

Read-only mode has two limits to plan for:

* **People can still widen Claude’s access:** Read-only mode allows some [Bundle changes](https://platform.claude.com/docs/en/manage-claude/claude-tag-api/read-only-mode-rules#bundle-changes). To catch some of them, have your pipeline compare each Bundle’s repositories, plugins, credentials, and domains with what it set.
* **Some refused changes have no endpoint:** For [changes that the API can’t make either](https://platform.claude.com/docs/en/manage-claude/claude-tag-api/read-only-mode-rules#needs-mode-off), such as disconnecting a workspace, an owner must turn read-only mode off. The mode then refuses no manual changes until an owner turns it back on.
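
The Bundle comparison from the first limit can be sketched as a set difference per field. This minimal sketch assumes your pipeline has already read each Bundle and reduced it to lists of identifiers. That dictionary shape, `find_drift`, and the sample Bundle, repository, and domain names are hypothetical and don’t reflect the API’s response format.

```python
# The four kinds of Bundle content to compare. The key names are assumptions.
BUNDLE_FIELDS = ("repositories", "plugins", "credentials", "domains")

# Assumed shape: Bundle name -> field -> list of identifiers.
Bundles = dict[str, dict[str, list[str]]]


def find_drift(expected: Bundles, actual: Bundles) -> dict:
    """Return what was added to or removed from each Bundle, by field."""
    drift: dict = {}
    # Check Bundles from both sides, treating a missing Bundle as empty.
    for name in sorted(expected.keys() | actual.keys()):
        for field in BUNDLE_FIELDS:
            want = set(expected.get(name, {}).get(field, []))
            have = set(actual.get(name, {}).get(field, []))
            if want != have:
                drift.setdefault(name, {})[field] = {
                    "added": sorted(have - want),  # Present, but not set by the pipeline.
                    "removed": sorted(want - have),  # Set by the pipeline, but now missing.
                }
    return drift


# Hypothetical data: someone added a repository to the Bundle by hand.
set_by_pipeline = {
    "backend": {
        "repositories": ["example-org/api"],
        "domains": ["docs.example.com"],
    }
}
current = {
    "backend": {
        "repositories": ["example-org/api", "example-org/billing"],
        "domains": ["docs.example.com"],
    }
}

print(find_drift(set_by_pipeline, current))
# {'backend': {'repositories': {'added': ['example-org/billing'], 'removed': []}}}
```

Entries under `added` are the ones that can widen Claude’s access. Because the sketch compares identifiers only, it misses any change that leaves an identifier the same.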

## Reference

<CardGroup cols={2}>
  <Card title="Claude Tag read-only mode rules" icon="lock" href="https://platform.claude.com/docs/en/manage-claude/claude-tag-api/read-only-mode-rules">
    Look up which manual changes the mode refuses and allows
  </Card>

  <Card title="Claude Tag setting values and inheritance" icon="sliders" href="https://platform.claude.com/docs/en/manage-claude/claude-tag-api/setting-values">
    Look up each setting’s values, limits, and inheritance rule
  </Card>
</CardGroup>