---
title: Manage Claude Tag with Terraform
url: https://platform.claude.com/docs/en/manage-claude/claude-tag-api/terraform
description: Declare and import Slack channel and workspace settings, and stop managing or remove a channel.
featureMetadata:
  status: beta
  betaHeader: experimental-claude-tag-2026-10-21
---

> **Beta:** The Claude Tag API is available to Claude Enterprise organizations only.

Terraform manages systems from configuration files. The `anthropic_beta_claude_tag_*` resources in Anthropic’s Terraform provider call the [Claude Tag API](https://platform.claude.com/docs/en/manage-claude/claude-tag-api) for you, so changes to Claude’s behavior in Slack go through the same review as your infrastructure changes.

## When to use Terraform for Claude Tag

Use Terraform for Claude Tag when you:

* Keep your other configuration in Terraform
* Want to review a plan before Claude’s settings change in Slack

If you run your own pipeline, [sync settings from version control](https://platform.claude.com/docs/en/manage-claude/claude-tag-api/settings#sync) with the API instead.

## How Terraform for Claude Tag works

A resource declares the complete settings of one Slack channel or workspace. Terraform [clears any setting that you leave out](https://platform.claude.com/docs/en/manage-claude/claude-tag-api/terraform-rules#what-terraform-clears), except a channel’s [reply mode](https://platform.claude.com/docs/en/manage-claude/claude-tag-api/setting-values#reply-mode). An [inherited value](https://platform.claude.com/docs/en/manage-claude/claude-tag-api/setting-values#inheritance) then applies in place of the cleared setting. For example, a channel falls back to the workspace’s value.
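
As a minimal sketch of this rule, assume a channel that already has stored instructions. The resource name and Slack IDs are this page’s example values, so replace them with your own. Because the block declares only `enabled`, an apply should clear the stored instructions:

```hcl
# Assumption: this channel already has instructions stored in Claude Tag.
resource "anthropic_beta_claude_tag_slack_channel" "incidents" {
  slack = {
    workspace_id = "T01ABCD2EFG" # Example Slack workspace ID
    channel_id   = "C0123456789" # Example Slack channel ID
  }

  settings = {
    enabled = true
    # `instructions` is left out, so an apply clears the stored value.
    # Reply mode is the exception: leaving it out doesn't clear it.
  }
}
```

Treat `settings` as the full desired state rather than a list of changes, and read the plan for cleared values before you apply.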

## Before you begin

You need the [Claude Tag API prerequisites](https://platform.claude.com/docs/en/manage-claude/claude-tag-api#prerequisites) and the following:

* **An Enterprise Admin API key:** The provider reads the key from the `ANTHROPIC_API_KEY` environment variable. The key needs the `read:claude_tag` scope, plus `write:claude_tag` to apply changes.
* **A configured provider:** Install the [Terraform provider](https://platform.claude.com/docs/en/cli-sdks-libraries/sdks/terraform). In the provider block, set `organization_id` to your Claude Enterprise organization’s ID. [Provider configuration](https://platform.claude.com/docs/en/manage-claude/claude-tag-api/terraform-rules#provider-configuration) says where to find the ID.
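
A minimal sketch of the provider block follows. It assumes that the provider’s local name is `anthropic`, which is inferred from the resource prefix, and the variable name `claude_organization_id` is hypothetical. It leaves out the `required_providers` entry, which comes from the provider’s installation instructions:

```hcl
# Hypothetical variable name: use whatever fits your configuration.
variable "claude_organization_id" {
  type        = string
  description = "ID of the Claude Enterprise organization"
}

# Assumption: the local provider name is "anthropic".
provider "anthropic" {
  organization_id = var.claude_organization_id

  # The API key isn't set here. The provider reads it from
  # the ANTHROPIC_API_KEY environment variable.
}
```

You can supply the variable through the `TF_VAR_claude_organization_id` environment variable. Keeping the API key in the environment keeps it out of version control.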

## Manage a channel

Add a channel resource to [set a channel up in Claude Tag](https://platform.claude.com/docs/en/manage-claude/claude-tag-api/channel-rules#set-up-and-ownership) and manage its settings. First, [look up the channel](https://platform.claude.com/docs/en/manage-claude/claude-tag-api/settings#change-a-channel) with the API:

* **The lookup doesn’t return the channel:** Add the resource.
* **The lookup returns the channel:** The channel is already set up. [Import the channel](https://platform.claude.com/docs/en/manage-claude/claude-tag-api/terraform#import), or write each setting that you want to keep in `settings`.

<Warning>
  If the channel is already set up, the first apply clears stored settings that `settings` leaves out, and you can’t restore them. Inherited values then apply, which can turn Claude on or off.
</Warning>

Put Slack’s own IDs in `slack` and run `terraform apply`. This block turns Claude on in the channel and stores instructions:

```hcl
resource "anthropic_beta_claude_tag_slack_channel" "incidents" {
  slack = {
    workspace_id = "T01ABCD2EFG" # Slack's workspace ID, not the slws_ ID
    channel_id   = "C0123456789" # Slack's channel ID, not the slch_ ID
  }

  settings = {
    enabled = true

    instructions = <<-EOT
      Answer in the thread of the alert or report you're asked about.
      Lead with what's broken and who's affected, then the next step.
    EOT
  }
}
```

Don’t point `slack` at another channel later. That change is a [channel replacement](https://platform.claude.com/docs/en/manage-claude/claude-tag-api/terraform-rules#replace-the-channel): with deletion protection off, it removes the first channel and deletes its sessions and memory. You can’t undo it.
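
One way to move to a different channel without a replacement is sketched here: release the first channel with a `removed` block and declare the second channel under a new address. The resource name `incidents_new` and the channel ID `C0987654321` are hypothetical, and the sketch assumes that the second channel isn’t set up yet:

```hcl
# Replaces the original resource block. The first channel leaves
# Terraform state but stays in Claude Tag.
removed {
  from = anthropic_beta_claude_tag_slack_channel.incidents

  lifecycle {
    destroy = false
  }
}

# Hypothetical name and channel ID for the second channel.
# Assumption: this channel isn't set up in Claude Tag yet.
resource "anthropic_beta_claude_tag_slack_channel" "incidents_new" {
  slack = {
    workspace_id = "T01ABCD2EFG"
    channel_id   = "C0987654321"
  }

  settings = {
    enabled = true
  }
}
```

Because the two channels have different addresses, the plan shouldn’t show a replacement. Check that it lists nothing to destroy before you apply.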

## Manage a workspace

Add a workspace resource to manage the settings of a Slack workspace that’s already set up, such as one that an organization owner connected. Write each setting that you want to keep in `settings`, or [import the workspace](https://platform.claude.com/docs/en/manage-claude/claude-tag-api/terraform#import) instead.

Before you turn Claude on in a newly connected workspace, check the [Claude Tag spend limit](https://claude.com/docs/claude-tag/admins/set-spend-limit). Claude Tag has no monthly limit of its own until someone saves one in claude.ai.

<Warning>
  The first apply of a workspace resource clears stored settings that `settings` leaves out, and you can’t restore them. Clearing them can turn Claude on or off.
</Warning>

This example turns Claude on in every channel that doesn’t set its own value. The data source finds the workspace’s [`slws_` ID](https://platform.claude.com/docs/en/manage-claude/claude-tag-api/rules-and-limits#ids) from Slack’s own ID:

```hcl
data "anthropic_beta_claude_tag_slack_workspace" "main" {
  find_one_by = {
    slack_workspace_id = "T01ABCD2EFG"
  }
}

resource "anthropic_beta_claude_tag_slack_workspace" "main" {
  # The slws_ ID that the data source found
  id = data.anthropic_beta_claude_tag_slack_workspace.main.id

  settings = {
    enabled = true
  }
}
```

Destroying the workspace resource keeps the workspace and its settings.
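
The workspace’s value reaches only channels that don’t set their own. As a sketch, a channel resource alongside the workspace resource above could opt one channel out. The resource name `quiet` and the channel ID `C0555555555` are hypothetical:

```hcl
# Hypothetical channel that should stay off while the workspace is on.
resource "anthropic_beta_claude_tag_slack_channel" "quiet" {
  slack = {
    workspace_id = "T01ABCD2EFG"
    channel_id   = "C0555555555" # Hypothetical Slack channel ID
  }

  settings = {
    # The channel's own value applies instead of the workspace's value.
    enabled = false
  }
}
```

If you later leave `enabled` out of this block, Terraform clears it and the channel inherits the workspace’s value again.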

## Import a channel or workspace

To manage a channel that’s already set up and keep its stored settings, import it:

1. [Find the channel’s `slch_` ID](https://platform.claude.com/docs/en/manage-claude/claude-tag-api/settings#change-a-channel), which isn’t Slack’s own ID.

2. Instead of writing a resource block, add an `import` block with the `slch_` ID:

   ```hcl
   import {
     to = anthropic_beta_claude_tag_slack_channel.incidents
     id = "slch_011CZkZmRt4vNq8sHbYw2KdX"
   }
   ```

3. Run `terraform plan -generate-config-out=channel.tf`. Terraform writes a resource block with the stored settings to `channel.tf`.

4. Review the generated settings.

5. Run `terraform apply`. You can then delete the `import` block.

Import a workspace the same way, with an `anthropic_beta_claude_tag_slack_workspace` address and the `slws_` ID that [List Slack Workspaces](https://platform.claude.com/docs/en/api/beta/organization/claude_tag/slack_workspaces/list) returns.
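
A minimal sketch of a workspace `import` block follows. The resource name `main` matches this page’s workspace example, and the ID is a placeholder rather than a real value:

```hcl
import {
  to = anthropic_beta_claude_tag_slack_workspace.main

  # Placeholder: use the slws_ ID that List Slack Workspaces returns.
  id = "slws_REPLACE_WITH_YOUR_ID"
}
```

Then run `terraform plan -generate-config-out=workspace.tf`, where `workspace.tf` is an example name for a file that doesn’t exist yet. Review the generated settings and apply.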

## Stop managing a channel

Use `removed` blocks to stop managing a channel with Terraform while keeping it in Claude Tag.

<Steps>
  <Step title="Keep the channel">
    Replace the channel’s resource block with a `removed` block that sets `destroy = false`:

    ```hcl
    removed {
      from = anthropic_beta_claude_tag_slack_channel.incidents

      lifecycle {
        destroy = false # Drop the channel from state without removing it
      }
    }
    ```
  </Step>

  <Step title="Keep any Bundle attachments">
    An `anthropic_beta_claude_tag_bundle_target` resource attaches a [Claude Tag Bundle](https://platform.claude.com/docs/en/manage-claude/claude-tag-api/bundles), and destroying the resource detaches the Bundle. If the channel has any of these resources, replace each one with a `removed` block that sets `destroy = false`.
  </Step>

  <Step title="Apply the change">
    Run `terraform apply`.
  </Step>
</Steps>
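
Put together, the steps above can be sketched as follows for a channel with one Bundle attachment. The attachment’s resource name, `incidents_bundle`, is hypothetical, so use the address from your own configuration:

```hcl
# Keep the channel in Claude Tag.
removed {
  from = anthropic_beta_claude_tag_slack_channel.incidents

  lifecycle {
    destroy = false
  }
}

# Keep the Bundle attached. "incidents_bundle" is a hypothetical name.
removed {
  from = anthropic_beta_claude_tag_bundle_target.incidents_bundle

  lifecycle {
    destroy = false
  }
}
```

Repeat the second block for each attachment. Before you apply, check that the plan lists nothing to destroy.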

## Remove a channel

Destroy the channel resource to [remove a channel from Claude Tag](https://platform.claude.com/docs/en/manage-claude/claude-tag-api/remove-a-channel).

After removal, the channel inherits whether Claude is on, so Claude can become active in it again. If you only want Claude off, keep the resource and set `enabled = false` in `settings`.
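
As a sketch, assuming the `incidents` channel from this page’s earlier example, turning Claude off without a removal could look like this:

```hcl
# Assumption: this is the existing "incidents" resource, edited in place.
resource "anthropic_beta_claude_tag_slack_channel" "incidents" {
  slack = {
    workspace_id = "T01ABCD2EFG"
    channel_id   = "C0123456789"
  }

  settings = {
    # An explicit false applies instead of an inherited value.
    enabled = false

    # Still declared, so the apply doesn't clear it.
    instructions = <<-EOT
      Answer in the thread of the alert or report you're asked about.
      Lead with what's broken and who's affected, then the next step.
    EOT
  }
}
```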

<Warning>
  Removing a channel can’t be undone. It deletes the channel’s settings, sessions, memory, and [other Claude Tag data](https://platform.claude.com/docs/en/manage-claude/claude-tag-api/remove-a-channel#after-removal), even if Terraform didn’t set the channel up.
</Warning>

The resource has [deletion protection](https://platform.claude.com/docs/en/manage-claude/claude-tag-api/terraform-rules#deletion-protection), so a removal takes two applies:

<Steps>
  <Step title="Turn off protection and Claude">
    Set `deletion_protection = false` on the resource, outside `settings`. The API usually refuses a removal while Claude is on, even by inheritance, so also set `enabled = false` in `settings`.

    With a [restricted compliance configuration](https://platform.claude.com/docs/en/manage-claude/claude-tag-api/terraform-rules#restricted-compliance), removal works while Claude is on, so don’t change `enabled`.

    Run `terraform apply`.
  </Step>

  <Step title="Destroy the resource">
    Check the channel in claude.ai first, because removal also deletes configuration that Terraform doesn’t show, such as the channel’s list of plugins.

    Next, [export any transcripts](https://platform.claude.com/docs/en/manage-claude/compliance-sessions#retrieve-remote-sessions) that you must keep. Transcripts identify the channel by its [agent ID](https://platform.claude.com/docs/en/manage-claude/claude-tag-api/activity-feed-events#ids). Then, delete the resource block and run `terraform apply` again.
  </Step>
</Steps>
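
A minimal sketch of the configuration for the first apply follows. It assumes the `incidents` channel from this page’s earlier example and an organization without a restricted compliance configuration:

```hcl
# Assumption: no restricted compliance configuration. With one,
# leave `enabled` unchanged.
resource "anthropic_beta_claude_tag_slack_channel" "incidents" {
  # Set on the resource itself, outside `settings`.
  deletion_protection = false

  slack = {
    workspace_id = "T01ABCD2EFG"
    channel_id   = "C0123456789"
  }

  settings = {
    # The API usually refuses a removal while Claude is on.
    enabled = false

    # Still declared, so the first apply doesn't clear it.
    instructions = <<-EOT
      Answer in the thread of the alert or report you're asked about.
      Lead with what's broken and who's affected, then the next step.
    EOT
  }
}
```

For the second apply, delete this whole block. Leaving the other settings in place until then means you can still stop after the first apply without losing them.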

If an apply fails, check [when the API refuses a removal](https://platform.claude.com/docs/en/manage-claude/claude-tag-api/terraform-rules#removal-conditions) or look up the error in [Claude Tag API troubleshooting](https://platform.claude.com/docs/en/manage-claude/claude-tag-api/troubleshooting).

## Considerations

Terraform reverts most manual edits: the next apply undoes most [changes made outside Terraform](https://platform.claude.com/docs/en/manage-claude/claude-tag-api/terraform-rules#outside-changes). To block most manual edits before they happen, use [Claude Tag read-only mode](https://platform.claude.com/docs/en/manage-claude/claude-tag-api/read-only-mode).

## Reference

<CardGroup cols={2}>
  <Card title="Claude Tag Terraform rules" icon="code" href="https://platform.claude.com/docs/en/manage-claude/claude-tag-api/terraform-rules">
    Look up resources, data sources, and what an apply clears or removes
  </Card>

  <Card title="Claude Tag setting values and inheritance" icon="sliders" href="https://platform.claude.com/docs/en/manage-claude/claude-tag-api/setting-values">
    Look up each setting’s values, limits, and inheritance rule
  </Card>
</CardGroup>
