---
title: Claude Tag API troubleshooting
url: https://platform.claude.com/docs/en/manage-claude/claude-tag-api/troubleshooting
description: Fix a failed Claude Tag API request by its HTTP status or error code.
featureMetadata:
  status: beta
  betaHeader: experimental-claude-tag-2026-10-21
---

> **Beta:** The Claude Tag API is available to Claude Enterprise organizations only.

If you call the [Claude Tag API](https://platform.claude.com/docs/en/manage-claude/claude-tag-api) with the SDK or the `ant` CLI, first install the latest version from [Client SDKs](https://platform.claude.com/docs/en/cli-sdks-libraries/overview#client-sdks) or [CLI installation](https://platform.claude.com/docs/en/cli-sdks-libraries/cli/quickstart#installation).

Errors follow the standard shape in [Claude API errors](https://platform.claude.com/docs/en/api/errors). When one status has several causes, the response can include `error.details.error_code`. Look that code up in this page’s [list of error codes](https://platform.claude.com/docs/en/manage-claude/claude-tag-api/troubleshooting#errors). If the response has no code, use the section for its HTTP status.
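
The following minimal sketch picks what to look up: the error code if the response has one that you recognize, and otherwise the status. The path `error.details.error_code` comes from this page. The function name and the `known_codes` parameter are hypothetical.

```python
import json


# Hypothetical helper, not part of any SDK.
def lookup_key(status: int, body: str, known_codes: set[str]) -> str:
    """Return the error code to look up, or the HTTP status as a fallback."""
    try:
        payload = json.loads(body)
    except json.JSONDecodeError:
        # A body that isn't JSON carries no code, so use the status.
        return str(status)
    if not isinstance(payload, dict):
        return str(status)
    # `details` and `error_code` can both be absent.
    error = payload.get("error") or {}
    code = (error.get("details") or {}).get("error_code")
    # A missing or unrecognized code falls back to the status.
    return code if code in known_codes else str(status)
```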

## A request returns `404` with no error code

If the request sets up a channel, first check the [conditions for channel setup](https://platform.claude.com/docs/en/manage-claude/claude-tag-api/troubleshooting#setup-404).

[List your workspaces](https://platform.claude.com/docs/en/manage-claude/claude-tag-api#basic-usage) with the same key and headers and no filter. That request names no resource, so its status shows the cause:

* **`200`:** Correct the IDs in the failed request. An ID in its path, body, or query names something that wasn’t found or that doesn’t belong to your organization. An ID for an [Enterprise Grid workspace that isn’t set up yet](https://platform.claude.com/docs/en/manage-claude/claude-tag-api/channel-rules#grid-workspaces-not-set-up) also returns `404`.

* **`404`:** The IDs aren’t the cause. Every endpoint returns `404` when one of these applies:

  * The beta header is missing. Send `anthropic-beta: experimental-claude-tag-2026-10-21`.
  * The API isn’t enabled for your organization. Check that yours is a [Claude Enterprise organization](https://platform.claude.com/docs/en/manage-claude/claude-tag-api#availability).

* **Any other status:** Fix that error first.
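
This check can be sketched as follows. The sketch assumes a hypothetical `list_workspaces` callable that you supply, which sends the unfiltered list request with the given headers and returns the HTTP status. It also assumes that `anthropic-beta` can hold several comma-separated values.

```python
from typing import Callable, Mapping

BETA = "experimental-claude-tag-2026-10-21"


# Hypothetical helper. `list_workspaces` is your own request function.
def diagnose_404(
    headers: Mapping[str, str],
    list_workspaces: Callable[[Mapping[str, str]], int],
) -> str:
    """Probe with the failed request's headers and return the next step."""
    status = list_workspaces(headers)
    if status == 200:
        return "correct the IDs"
    if status == 404:
        # Header names are case-insensitive, so compare them in lowercase.
        lowered = {name.lower(): value for name, value in headers.items()}
        # Assumption: several betas can be sent as a comma-separated list.
        betas = [b.strip() for b in lowered.get("anthropic-beta", "").split(",")]
        if BETA not in betas:
            return "send the beta header"
        return "check that the API is enabled"
    return f"fix the {status} error first"
```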

### A stored channel or workspace ID returns `404`

Look up the current ID: find the workspace in your list of workspaces, or [find the channel by Slack’s own IDs](https://platform.claude.com/docs/en/manage-claude/claude-tag-api/settings#change-a-channel). The channel or workspace was removed or received a new ID, as [When an ID changes](https://platform.claude.com/docs/en/manage-claude/claude-tag-api/channel-rules#id-changes) explains.

If listing your workspaces also fails, the ID might still be valid. Keep it and fix that error first.

### A credential’s ID returns `404`

[List the Bundle’s credentials](https://platform.claude.com/docs/en/manage-claude/claude-tag-api/credentials#read) and look for one with the same name and hosts. A credential receives a new ID when someone replaces its secret in claude.ai, so a `404` doesn’t necessarily mean that it was deleted.
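
The following sketch finds candidates for the credential in a list that you already read. The field `allowed_hosts` appears in this page’s error messages, and a credential’s name is in `display_name`. The function name is hypothetical.

```python
# Hypothetical helper. Each credential has `display_name` and `allowed_hosts`.
def find_current_credentials(credentials: list[dict], name: str, hosts: list[str]) -> list[dict]:
    """Return the credentials with this name and the same set of hosts."""
    wanted = set(hosts)  # Compare as sets so that host order doesn't matter.
    return [
        credential
        for credential in credentials
        if credential["display_name"] == name and set(credential["allowed_hosts"]) == wanted
    ]
```

The function returns a list rather than one credential so that you can inspect the result when there’s no match or more than one.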

### Setting up a channel returns `404`

Check these conditions in Slack. A setup request ([Set Up Slack Channel](https://platform.claude.com/docs/en/api/beta/organization/claude_tag/slack_channels/create)) confirms them before it sets the channel up:

* The channel is in the workspace.
* The channel isn’t archived.
* The channel is visible to Claude’s Slack app.
* The workspace has the app installed. If your organization owns the workspace through an [Enterprise Grid](https://platform.claude.com/docs/en/manage-claude/claude-tag-api/channel-rules#enterprise-grid), the app must be installed on the Grid.

## A request returns `401`

Send an [Enterprise Admin API key](https://platform.claude.com/docs/en/manage-claude/admin-api-keys#create-a-key-for-a-claude-enterprise-organization) in the `x-api-key` header. A `401` means that the header is missing or that the API doesn’t recognize the key.
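
One way to rule out a missing header is to fail before you send the request. This minimal sketch builds only the two headers that this page names, so your requests might need others. The environment variable `CLAUDE_TAG_ADMIN_KEY` and the function name are hypothetical.

```python
import os
from typing import Mapping


# Hypothetical helper. CLAUDE_TAG_ADMIN_KEY is an assumed variable name.
def build_headers(env: Mapping[str, str] = os.environ) -> dict[str, str]:
    """Return the key and beta headers, or raise if no key is configured."""
    # Strip whitespace, such as a newline copied along with the key.
    key = env.get("CLAUDE_TAG_ADMIN_KEY", "").strip()
    if not key:
        raise ValueError("CLAUDE_TAG_ADMIN_KEY is not set")
    return {
        "x-api-key": key,
        "anthropic-beta": "experimental-claude-tag-2026-10-21",
    }
```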

## A request returns `403`

Find the response’s code in [Access errors](https://platform.claude.com/docs/en/manage-claude/claude-tag-api/troubleshooting#access-errors). The cause is the kind of key, its scopes, or a change that your organization can’t make.

If the response has no code, check these causes:

* **The request came from a Claude sandbox with restricted network access:** Send it from outside the sandbox.
* **Your organization uses a [customer-managed encryption key](https://platform.claude.com/docs/en/manage-claude/cmek) (CMEK):** Any request for the repositories, plugins, credentials, or domain entries of a [Claude Tag Bundle](https://platform.claude.com/docs/en/manage-claude/claude-tag-api/bundles) can return `403`, even a read. Ask your Anthropic account team which [restrictions on Bundle changes](https://platform.claude.com/docs/en/manage-claude/claude-tag-api/bundle-rules-and-limits#restricted-organizations) apply.

## A request returns `400` with no error code

Correct the problem that the error message names. Either the input is invalid, or the operation doesn’t apply to this channel, workspace, Bundle, or organization.

For example, these are invalid in a Bundle request:

* A repository entry in none of the [repository entry forms](https://platform.claude.com/docs/en/manage-claude/claude-tag-api/bundle-rules-and-limits#entry-forms)
* An unknown field in a plugins request
* An added plugin entry that isn’t a plugin ID

## A change returns `409`

If the response has an error code, look it up in the [list of error codes](https://platform.claude.com/docs/en/manage-claude/claude-tag-api/troubleshooting#errors).

Otherwise, read the resource again, and resend the change if you still need it. A `409` with no code means that something else changed or removed the resource while your request ran.

A change that finishes between your read and your write doesn’t cause a `409`, as [Repeated and overlapping changes](https://platform.claude.com/docs/en/manage-claude/claude-tag-api/rules-and-limits#repeats) explains.

After a `409`, the API has made none of the changes that you asked for, with two exceptions:

* A setup request might have set the channel up, in which case it returns [`slack_channel_set_up_settings_conflict`](https://platform.claude.com/docs/en/manage-claude/claude-tag-api/troubleshooting#slack-channel-set-up-settings-conflict).
* On a channel shared across workspaces of an Enterprise Grid, a change to the [reply mode](https://platform.claude.com/docs/en/manage-claude/claude-tag-api/setting-values#reply-mode-rules) might have taken effect. Read the channel to check.
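
A read-then-resend loop might look like the following sketch. The callables `read`, `still_needed`, and `write` are hypothetical stand-ins for your own requests, and the limit of three attempts is an assumption.

```python
from typing import Callable, Optional


# Hypothetical helper. `read` returns None when the resource is gone,
# and `write` returns (HTTP status, error code or None).
def change_with_reread(
    read: Callable[[], Optional[dict]],
    still_needed: Callable[[dict], bool],
    write: Callable[[], tuple[int, Optional[str]]],
    max_attempts: int = 3,  # Assumed limit.
) -> str:
    """Resend after a 409 with no code, reading the resource before each write."""
    for _ in range(max_attempts):
        current = read()
        if current is None:
            return "removed"
        if not still_needed(current):
            return "not needed"
        status, error_code = write()
        if status != 409:
            return f"status {status}"
        if error_code is not None:
            # A 409 with a code has its own fix, so don't resend it here.
            return error_code
    return "still conflicting"
```

Because the loop reads before every write, it skips the resend when the change already took effect, as a reply mode change might have.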

## A request returns `429`

Wait the number of seconds in the `retry-after` header, and then resend the request. Your organization is over one of the [Claude Tag API rate limits](https://platform.claude.com/docs/en/manage-claude/claude-tag-api/rules-and-limits#rate-limits), or Slack limited a setup request’s channel lookup.
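
The following minimal sketch waits for `retry-after` seconds between attempts. The `send` callable is hypothetical, and the retry limit and the one-second fallback for a missing header are assumptions.

```python
import time
from typing import Callable, Mapping


# Hypothetical helper. `send` returns (HTTP status, response headers).
def send_respecting_retry_after(
    send: Callable[[], tuple[int, Mapping[str, str]]],
    max_retries: int = 5,  # Assumed limit.
    sleep: Callable[[float], None] = time.sleep,
) -> int:
    """Resend after each 429 and return the last status."""
    status, headers = send()
    for _ in range(max_retries):
        if status != 429:
            break
        # Header names are case-insensitive.
        lowered = {name.lower(): value for name, value in headers.items()}
        # Assumption: wait one second if the header is absent.
        sleep(float(lowered.get("retry-after", "1")))
        status, headers = send()
    return status
```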

## A request returns `500`

Follow the steps in [A request returns `503`](https://platform.claude.com/docs/en/manage-claude/claude-tag-api/troubleshooting#503). A `500` is an internal error.

## A request returns `503`

Resend the unchanged request with exponential backoff unless it [creates a Bundle](https://platform.claude.com/docs/en/manage-claude/claude-tag-api/rules-and-limits#repeats) or is for [a Bundle’s repositories or plugins](https://platform.claude.com/docs/en/manage-claude/claude-tag-api/troubleshooting#503-bundle-lists). A `503` is usually temporary.

The response doesn’t say whether a change was stored:

* **On a setup request:** The response has no error code, and the channel might already be set up.
* **On a request that adds a credential or domain entry:** If the first request was stored, the resend returns [`credential_already_exists`](https://platform.claude.com/docs/en/manage-claude/claude-tag-api/troubleshooting#credential-already-exists) or [`domain_already_exists`](https://platform.claude.com/docs/en/manage-claude/claude-tag-api/troubleshooting#domain-already-exists).
* **On a `DELETE` request:** If the resend returns `404`, the resource is already gone. For a credential, first [check that its ID didn’t change](https://platform.claude.com/docs/en/manage-claude/claude-tag-api/troubleshooting#credential-id-404).

Limit your retries. If they all fail, see [A `503` doesn’t clear](https://platform.claude.com/docs/en/manage-claude/claude-tag-api/troubleshooting#503-persists).
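
The following sketch resends with limited exponential backoff and then interprets the last response. The `send` callable, the `safe_to_resend` flag, and the delay values are assumptions. Pass `safe_to_resend=False` for a request that creates a Bundle or is for a Bundle’s repositories or plugins.

```python
import time
from typing import Callable, Optional

ALREADY_EXISTS = {"credential_already_exists", "domain_already_exists"}


# Hypothetical helper. `send` returns (HTTP status, error code or None).
def resend_with_backoff(
    send: Callable[[], tuple[int, Optional[str]]],
    method: str,
    safe_to_resend: bool,
    max_retries: int = 4,  # Assumed limit.
    base_delay: float = 1.0,  # Assumed first delay, in seconds.
    sleep: Callable[[float], None] = time.sleep,
) -> str:
    """Resend on 500 or 503 and describe the outcome."""
    status, code = send()
    resent = False
    for attempt in range(max_retries if safe_to_resend else 0):
        if status not in (500, 503):
            break
        sleep(base_delay * 2**attempt)  # The delay doubles on each retry.
        status, code = send()
        resent = True
    if resent and code in ALREADY_EXISTS:
        return "probably stored by the first request"
    if resent and method == "DELETE" and status == 404:
        # For a credential, also check that its ID didn't change.
        return "already gone"
    return f"status {status}"
```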

### A `503` on repositories or plugins

Read the list again to see what was stored. If you still need the change, retry with exponential backoff. Limit your retries, because some causes don’t clear on their own.

If the failed request added many plugins, split it into several requests. Each request replaces the whole list, so send the current list plus a few more plugins each time.
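
The following minimal sketch builds the list for the next request from a fresh read. The function name is hypothetical, and the batch size of five is an assumption.

```python
from typing import Optional


# Hypothetical helper. Call it again after each fresh read of the list.
def next_plugin_list(
    current: list[str],
    to_add: list[str],
    batch_size: int = 5,  # Assumed value for "a few more".
) -> Optional[list[str]]:
    """Return the current list plus the next batch, or None when nothing is left."""
    # dict.fromkeys drops duplicates and keeps the original order.
    missing = [plugin for plugin in dict.fromkeys(to_add) if plugin not in current]
    if not missing:
        return None
    # Keep every current entry, because the request replaces the whole list.
    return current + missing[:batch_size]
```

Reading the list before each call means that plugins stored by an earlier, failed request aren’t counted as missing.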

The cause depends on which list the request was for:

| List | Cause | What the API might have stored |
| ----- | ----- | ----- |
| Repositories | GitHub failed or refused Claude’s requests, or Anthropic couldn’t complete a check. | Part or all of the change |
| Plugins | Anthropic couldn’t read the list or complete a check. | The change |

### A `503` doesn’t clear

Stop retrying and check these causes:

* **The request adds or updates something in a Bundle:** Ask your Anthropic account team whether your organization stores data outside the US. Such an organization gets a `503` whenever it adds a repository or plugin. The same goes for adding or updating a credential or domain entry.
* **The request is for repositories:** Check that no GitHub organization in the Bundle blocks Claude’s GitHub App, for example with an IP allowlist.

If neither applies, contact support.

## Errors

Handle an unlisted code by its HTTP status.

In a message, braces mark a part that varies, and “place” means a channel or workspace.

### Access errors

Access errors have status `403`.

#### `organization_level_scoped_api_key_required`

```text wrap
this API takes a scoped API key that is bound at the organization level
```

The key that you sent isn’t an Enterprise Admin API key that belongs to the organization as a whole. Ask your primary owner for one.

#### `api_key_scope_missing`

```text wrap
the API key lacks the scope this request needs: `read:claude_tag` for a read, `write:claude_tag` for a change
```

The key lacks the scope that the endpoint requires. Use a key with the right [Claude Tag scopes](https://platform.claude.com/docs/en/manage-claude/claude-tag-api/rules-and-limits#scopes).

#### `claude_tag_writes_not_enabled`

```text wrap
changes through the Claude Tag API are not enabled for this organization
```

Your organization can only read through this API. Ask your Anthropic account team what your organization can change.

#### `claude_tag_credentials_not_enabled`

```text wrap
Bundle Credentials are not enabled for this organization; an organization owner can delete the credential in claude.ai
```

You tried to delete a credential, but your organization can’t use the credential endpoints. Ask an organization owner to delete it in claude.ai.

#### `compliance_configuration_restricted`

```text wrap
this organization's compliance configuration does not let Claude Tag store anything new
```

This code has two causes:

* **A restricted compliance configuration, such as zero data retention:** The API refuses every `POST` request, even one that only clears a value.
* **A customer-managed encryption key:** The API can refuse some requests, as listed for [organizations with restricted changes](https://platform.claude.com/docs/en/manage-claude/claude-tag-api/bundle-rules-and-limits#restricted-organizations).

In either case, ask your Anthropic account team what your organization can change.

Under a restricted compliance configuration, the API still accepts `DELETE` requests. Unlike other organizations, yours can [remove a channel](https://platform.claude.com/docs/en/manage-claude/claude-tag-api/remove-a-channel#remove) while Claude is on in it.

#### `remote_sessions_not_enabled`

```text wrap
adding {repositories, Plugins, credentials, or domains} through the Claude Tag API is not enabled for this organization
```

Your organization isn’t enabled to run Claude’s sessions in the cloud, so it can’t add repositories or plugins. It also can’t add or update credentials or domain entries. Ask your Anthropic account team what your organization can change.

### Settings and channel errors

Settings and channel errors have status `400`, except for `environment_not_found`, which has status `404`.

#### `environment_not_found`

```text wrap
settings.environment_id: names no environment the organization can use
```

The environment setting names no [environment or runner pool](https://platform.claude.com/docs/en/manage-claude/claude-tag-api/setting-values#accepted-values) that your organization can use here. Correct that setting, not the ID in the path.

#### `environment_archived`

```text wrap
settings.environment_id: the environment is archived
```

The environment setting names an archived environment. Name an active one.

#### `runner_pool_restricted`

The message is one of these:

```text wrap
settings.environment_id: names a restricted runner pool, which an organization owner chooses in claude.ai
```

```text wrap
settings.environment_id: this place runs on a restricted runner pool, which an organization owner changes in claude.ai
```

The request would put a channel or workspace on a [restricted runner pool](https://platform.claude.com/docs/en/manage-claude/claude-tag-api/setting-values#restricted-pools) or take it off one. Ask an organization owner to make the change in claude.ai.

#### `slack_channel_enabled`

```text wrap
id: Claude is on in this channel; set `enabled` to false on the channel and then remove it
```

You tried to remove a channel whose own or inherited setting turns Claude on. Turn Claude off in the channel, and then remove it.
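
That sequence can be sketched as follows. The callables `remove` and `set_enabled` are hypothetical stand-ins for your own removal and update requests on the channel.

```python
from typing import Callable, Optional


# Hypothetical helper. `remove` returns (HTTP status, error code or None),
# and `set_enabled` updates the channel and returns the HTTP status.
def remove_channel(
    remove: Callable[[], tuple[int, Optional[str]]],
    set_enabled: Callable[[bool], int],
) -> int:
    """Remove the channel, turning Claude off first if the API asks for that."""
    status, code = remove()
    if code != "slack_channel_enabled":
        return status
    update_status = set_enabled(False)
    if update_status >= 400:
        # Claude might still be on, so report the update's error instead.
        return update_status
    status, _ = remove()
    return status
```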

### Channel setup errors

A setup request sets the channel up and then applies its settings. A channel setup error means that only the first step succeeded. The response holds the new channel’s ID in `error.details.slack_channel_id`:

```json
{
  "type": "error",
  "error": {
    "type": "invalid_request_error",
    "message": "settings.model: must be a model the organization is offered",
    "details": {
      "error_code": "slack_channel_set_up_settings_refused",
      "slack_channel_id": "slch_011CZkZmRt4vNq8sHbYw2KdX"
    }
  },
  "request_id": "req_018EeWyXxfu5pfWkrYcMdjWG"
}
```

On a channel that’s already set up, a setup request works like an update and returns an update’s errors. After a refusal, the channel keeps what it stored, apart from the [reply mode exception](https://platform.claude.com/docs/en/manage-claude/claude-tag-api/troubleshooting#409) after a `409`.

#### `slack_channel_set_up_settings_refused`

```text wrap
settings.{setting}: {reason}
```

The API refused a setting with status `400`, and the channel stays set up with nothing stored. Correct the setting, and then [change the channel’s settings](https://platform.claude.com/docs/en/manage-claude/claude-tag-api/settings#change-a-channel) or send the setup request again.

#### `slack_channel_set_up_environment_not_found`

```text wrap
settings.environment_id: names no environment the organization can use
```

The API didn’t find the environment and returned status `404`. The channel stays set up with nothing stored. Correct the environment setting, and then change the channel’s settings or send the setup request again.

#### `slack_channel_set_up_settings_conflict`

The message is one of these:

```text wrap
the settings changed while this request ran; read them again and retry
```

```text wrap
the place was removed while this request ran; read it again and retry
```

```text wrap
the channel changed while this request ran
```

Another change overlapped your request, which returned status `409` and stored no setting, apart from the [reply mode exception](https://platform.claude.com/docs/en/manage-claude/claude-tag-api/troubleshooting#409). That change might have removed or replaced the channel, so don’t rely on the returned ID. Send the setup request again if you still need it.
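
The three channel setup errors can be handled together, as in this minimal sketch. The codes and the `error.details` fields come from this page. The function name and its return values are hypothetical.

```python
from typing import Optional

# After these codes, the channel stays set up with nothing stored.
FIX_SETTING = {
    "slack_channel_set_up_settings_refused",
    "slack_channel_set_up_environment_not_found",
}


# Hypothetical helper. `body` is the parsed JSON error response.
def after_setup_error(body: dict) -> tuple[str, Optional[str]]:
    """Return the next step and the channel ID, if it's safe to use."""
    details = body["error"].get("details") or {}
    code = details.get("error_code")
    if code in FIX_SETTING:
        return "correct the setting", details.get("slack_channel_id")
    if code == "slack_channel_set_up_settings_conflict":
        # The channel might have been removed or replaced, so discard the ID.
        return "resend the setup request", None
    return "not a channel setup error", None
```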

### Bundle errors

Bundle errors have status `400`. They come from a request to change a Bundle’s instructions, repositories, plugins, credentials, or domain entries. [Organizations with restricted changes](https://platform.claude.com/docs/en/manage-claude/claude-tag-api/bundle-rules-and-limits#restricted-organizations) shows which organizations get each CMEK code.

#### `bundle_on_call`

```text wrap
bundle_id: the on-call bundle is edited in claude.ai
```

The Bundle belongs to your organization’s [on-call setup](https://claude.com/docs/claude-tag/admins/setup-oncall), so the API refuses even a request that would change nothing. Change the Bundle in claude.ai.

#### `bundle_attachment_not_supported`

The message is one of these:

```text wrap
bundle_id: the bundle has an attachment this API doesn't support editing, such as the organization, an environment, a member's account, a project, a member's one-to-one chat with Claude or an Enterprise Grid as a whole; it is edited in claude.ai
```

```text wrap
bundle_id: the bundle has an attachment this API doesn't support editing; its {plugins or credentials} are edited in claude.ai
```

The Bundle has an [unsupported attachment](https://platform.claude.com/docs/en/manage-claude/claude-tag-api/bundle-rules-and-limits#unsupported-attachments), so the API refuses even a request that would change nothing. You can still delete its credentials with the API. Make other changes in claude.ai.

#### `cmek_operation_unsupported`

The message is one of these:

```text wrap
{field}: entries cannot be added through this API for an organization that uses customer-managed encryption keys
```

```text wrap
this API stores no {credential or domain} for an organization that uses customer-managed encryption keys
```

Your organization uses CMEK, so it can’t add repositories or plugins. It also can’t add or update credentials or domain entries. Ask your Anthropic account team what your organization can change.

#### `cmek_not_ruled_out`

The message is one of these:

```text wrap
{field}: entries cannot be added through this API for an organization that may use customer-managed encryption keys
```

```text wrap
this API stores no {credential or domain} for an organization that may use customer-managed encryption keys
```

Your organization uses CMEK, is approved for it, or has a setup in which Anthropic can’t rule it out. The API refuses the same changes as for [`cmek_operation_unsupported`](https://platform.claude.com/docs/en/manage-claude/claude-tag-api/troubleshooting#cmek-operation-unsupported). Ask your Anthropic account team what your organization can change.

### Repository errors

Repository errors have status `400`. They come from a request with an [added repository entry](https://platform.claude.com/docs/en/manage-claude/claude-tag-api/bundle-rules-and-limits#what-you-can-send). An entry counts as added if it isn’t in the same list in a current read.
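
To see which entries in your request count as added, compare each list with the same list in a current read. Entries are strings, and this sketch compares them exactly. The function name is hypothetical.

```python
# Hypothetical helper. Compares the string entries exactly.
def added_entries(
    current: dict[str, list[str]],
    requested: dict[str, list[str]],
) -> dict[str, list[str]]:
    """Return, for each list in the request, the entries that it adds."""
    return {
        # Compare only with the list of the same name in the current read.
        field: [entry for entry in entries if entry not in current.get(field, [])]
        for field, entries in requested.items()
    }
```

Under this rule, an entry that you move from `read_only_repositories` to `repositories` counts as added.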

#### `repository_not_available`

```text wrap
an entry names nothing that Claude's GitHub App reaches in a GitHub organization connected in claude.ai; `details.repositories` lists each one
```

An added entry names nothing that the GitHub App reaches in a [connected GitHub organization](https://platform.claude.com/docs/en/manage-claude/claude-tag-api/bundle-rules-and-limits#connected-organizations). Check each entry in `error.details.repositories` against the connection in claude.ai and the App’s installation.

#### `repository_read_only`

```text wrap
repositories: an entry would raise read-only access that the bundle grants; send `read_only_repositories` too; `details.repositories` lists each one
```

You sent only `repositories` (csharp, go: `Repositories`), the write access list. An added entry covers a repository that’s read-only in the Bundle. Do one of the following:

* [Send both lists](https://platform.claude.com/docs/en/manage-claude/claude-tag-bundle-repositories#change-access) to give write access.
* Drop the entries in `error.details.repositories` to keep read-only access.

#### `repository_writable`

```text wrap
read_only_repositories: the bundle grants write access to what an entry names; send `repositories` too; `details.repositories` lists each one
```

You sent only `read_only_repositories` (java, php: `readOnlyRepositories`; csharp, go: `ReadOnlyRepositories`). An added entry names a repository that the Bundle grants write access to. Do one of the following:

* [Send both lists](https://platform.claude.com/docs/en/manage-claude/claude-tag-bundle-repositories#change-access) to make it read-only.
* Drop the entries in `error.details.repositories` to keep write access.
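
Dropping the refused entries works the same way for `repository_read_only` and `repository_writable`. This minimal sketch assumes that `error.details.repositories` is a list of strings written as you sent them. The function name is hypothetical.

```python
# Hypothetical helper. Assumes details.repositories lists the entries as sent.
def drop_refused_entries(entries: list[str], body: dict) -> list[str]:
    """Return the list to resend, without the entries that the error names."""
    refused = set(body["error"]["details"]["repositories"])
    # Keep the remaining entries in their original order.
    return [entry for entry in entries if entry not in refused]
```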

#### `repository_renamed`

```text wrap
an entry is a repository's former name; `details.current_names` gives the entry to send
```

An added entry is the former name of a [renamed repository](https://platform.claude.com/docs/en/manage-claude/claude-tag-api/bundle-rules-and-limits#renamed-repositories). Replace it with the current name from `error.details.current_names`, and send the list again.
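
The following sketch applies the replacements. It assumes that `error.details.current_names` maps each former name to its current name, so check the shape in a real response first. The function name is hypothetical.

```python
# Hypothetical helper. Assumes current_names maps former name -> current name.
def apply_renames(entries: list[str], current_names: dict[str, str]) -> list[str]:
    """Return the list to resend, with former names replaced."""
    renamed = [current_names.get(entry, entry) for entry in entries]
    # The current name might already be in the list, so drop duplicates in order.
    return list(dict.fromkeys(renamed))
```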

#### `repository_limit_exceeded`

The message is one of these:

```text wrap
a list to which the update adds an entry holds at most 1000 entries; `owner/*` in `repositories` grants a whole GitHub organization
```

```text wrap
the bundle would hold access in more GitHub accounts, or to more repositories in one, than a bundle can
```

The request is over one of the [repository limits](https://platform.claude.com/docs/en/manage-claude/claude-tag-api/bundle-rules-and-limits#repository-limits). Send a list that’s within them.

### Plugin errors

Plugin errors have status `400`. They come from a request that adds a plugin to a Bundle.

#### `plugin_not_available`

```text wrap
plugin_ids: names a Plugin that is not available to the organization
```

An added ID names no plugin that you can add. Check each ID in `error.details.plugin_ids` against [Conditions for adding plugins](https://platform.claude.com/docs/en/manage-claude/claude-tag-api/bundle-rules-and-limits#plugins-you-can-add).

If you get this error right after you upload the plugin, retry after its [content scan](https://platform.claude.com/docs/en/manage-claude/plugins-api#content-scanning) finishes.

#### `plugin_limit_exceeded`

```text wrap
plugin_ids: must hold at most 200 distinct entries when it adds one
```

The request adds a plugin and holds more than 200 distinct IDs. Send 200 or fewer.
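
You can check both conditions before you send the request, as in this minimal sketch. It assumes that a plugin counts as added if it isn’t in a current read of the list. The function name is hypothetical.

```python
MAX_DISTINCT_PLUGINS = 200


# Hypothetical helper. Assumes "added" means absent from the current list.
def exceeds_plugin_limit(current: list[str], requested: list[str]) -> bool:
    """Return True if the request adds a plugin and holds too many distinct IDs."""
    distinct = set(requested)  # Repeated IDs count once.
    adds_a_plugin = bool(distinct - set(current))
    return adds_a_plugin and len(distinct) > MAX_DISTINCT_PLUGINS
```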

### Credential errors

Credential errors come from a request to change a [Bundle’s credentials](https://platform.claude.com/docs/en/manage-claude/claude-tag-api/credentials). They have status `400`, with these exceptions:

* **Status `409`:** `credential_already_exists` and `credential_host_in_use`
* **Status `503`:** `create_outcome_unknown`

#### `credential_already_exists`

```text wrap
another credential of the bundle has the same allowed_hosts and path_prefixes
```

The Bundle already has a credential with these hosts and path prefixes. Its ID is in `error.details.credential_id`.

If you resent a request to add a credential, this is usually the one that your first request added, so you don’t need to do anything else. Otherwise, read the existing credential before you change it, because it might hold someone else’s secret, which you can’t restore.

If your credential should replace the existing one, compare their types:

* **Yours has the same type:** [Update the existing credential](https://platform.claude.com/docs/en/manage-claude/claude-tag-api/credentials#update) with your secret and settings, and `null` for each unused optional field. If you were updating another credential, you can delete that one.
* **Yours has another type:** [Delete the existing credential](https://platform.claude.com/docs/en/manage-claude/claude-tag-api/credentials#delete), which you can’t undo, and resend your request. It can still fail with another error.

After a refused update, your credential keeps its old hosts and paths.
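
The following sketch chooses the next step and builds an update body with `null` for each unused optional field. Both function names are hypothetical, and you supply the types and the names of the optional fields from the credential reference.

```python
import json


# Hypothetical helper. The types come from your request and a read of the existing one.
def next_step(resent_add: bool, replace: bool, my_type: str, existing_type: str) -> str:
    """Return what to do after credential_already_exists."""
    if resent_add:
        return "probably nothing"  # Usually your first request added it.
    if not replace:
        return "keep the existing credential"
    if my_type == existing_type:
        return "update the existing credential"
    return "delete the existing credential and resend"  # The delete can't be undone.


# Hypothetical helper. `optional_fields` holds field names that you supply.
def update_body(settings: dict, optional_fields: list[str]) -> str:
    """Serialize the update, sending null for each optional field you don't use."""
    unused = {field: None for field in optional_fields}
    # Values in `settings` override the None defaults; json.dumps writes None as null.
    return json.dumps({**unused, **settings})
```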

#### `credential_host_in_use`

```text wrap
allowed_hosts: covers a host that a read-only credential of the bundle also covers
```

A [read-only credential](https://platform.claude.com/docs/en/manage-claude/claude-tag-api/credential-rules#read-only) in the Bundle covers one of your hosts. Drop the host from your request, or remove it from that credential in claude.ai. Its ID is in `error.details.credential_id`.

#### `credential_auth_required`

```text wrap
auth: must include the secret in an update that lets the credential match more requests or changes another field of auth
```

You sent a [credential update](https://platform.claude.com/docs/en/manage-claude/claude-tag-api/credential-rules#updates) that needs the secret. Send it again with the secret in `auth` (csharp, go: `Auth`).

#### `credential_read_only`

```text wrap
the credential is read-only; it is changed in claude.ai
```

You tried to update or delete a [read-only credential](https://platform.claude.com/docs/en/manage-claude/claude-tag-api/credential-rules#read-only). Make the change in claude.ai.

#### `credential_host_not_allowed`

```text wrap
{allowed_hosts or auth.token_endpoint}: includes a host that no credential may reach
```

The request covers a host that no credential can reach, such as one of Anthropic’s own. Drop the host.

#### `credential_host_restricted`

```text wrap
{allowed_hosts or auth.token_endpoint}: a network rule of the organization blocks requests to a host, or holds them for approval
```

If the request was for a domain entry, see [`credential_host_restricted` on a domain entry](https://platform.claude.com/docs/en/manage-claude/claude-tag-api/troubleshooting#domain-host-restricted).

A domain entry, which the message calls a network rule, blocks one of the credential’s hosts or its token endpoint. The entry can be in any Bundle, even one that’s attached somewhere else. It counts even if it blocks only some methods or paths.

Drop the host if you don’t need it. Otherwise, find and change the entry:

1. [List your Bundles](https://platform.claude.com/docs/en/manage-claude/claude-tag-api/bundles#list-bundles) and [read each Bundle’s domain entries](https://platform.claude.com/docs/en/manage-claude/claude-tag-api/domains#read).
2. Look for a block entry that matches the host. Entries that require approval also appear as block entries.
3. If it’s safe to lift the block wherever the entry’s Bundle applies, update the entry. List only the hosts that must stay blocked, replacing any wildcard that covers your host. If no hosts must stay blocked, delete the entry. If the API refuses, make the change in claude.ai.

If you don’t find the entry, look in claude.ai, because the API doesn’t list [Bundles that Claude Tag manages](https://platform.claude.com/docs/en/manage-claude/claude-tag-api/bundle-rules-and-limits#claude-tag-managed). If it isn’t there either, ask your Anthropic account team.
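
The search for the block entry can be sketched as follows, once you’ve read each Bundle’s entries. Each entry has an `id`, a `match.hosts` list, and an `action` object whose `type` is `"block"` for a block entry. The function names are this example’s own.

```python
# Hypothetical helper. "*.example.com" covers every host under example.com, but not example.com itself.
def host_matches(pattern: str, host: str) -> bool:
    pattern, host = pattern.lower(), host.lower()
    if pattern.startswith("*."):
        # Keep the leading dot so that "badexample.com" doesn't match.
        return host.endswith(pattern[1:])
    return pattern == host


# Hypothetical helper. Each entry has `id`, `action.type`, and `match.hosts`.
def find_block_entries(
    entries_by_bundle: dict[str, list[dict]],
    host: str,
) -> list[tuple[str, str]]:
    """Return (Bundle ID, entry ID) for each block entry that covers the host."""
    # Methods and paths are ignored, because a partial block also counts.
    return [
        (bundle_id, entry["id"])
        for bundle_id, entries in entries_by_bundle.items()
        for entry in entries
        if entry["action"]["type"] == "block"
        and any(host_matches(p, host) for p in entry["match"]["hosts"])
    ]
```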

#### `credential_limit_exceeded`

```text wrap
the bundle holds as many credentials as it can
```

The Bundle is at its [credential limit](https://platform.claude.com/docs/en/manage-claude/claude-tag-api/credential-rules#limits). Delete a credential first, or use another Bundle.

#### `create_outcome_unknown`

```text wrap
the credential may or may not have been stored; send the request again, which adds no duplicate
```

The API couldn’t confirm that it added the credential. Resend the request, as [A request returns `503`](https://platform.claude.com/docs/en/manage-claude/claude-tag-api/troubleshooting#503) describes.

### Domain errors

Domain errors come from a request to change a [Bundle’s domain entries](https://platform.claude.com/docs/en/manage-claude/claude-tag-api/domains), which the messages call Bundle Domains. The errors have status `400`, except for `domain_already_exists`, which has status `409`.

#### `domain_already_exists`

```text wrap
another Bundle Domain of the bundle has the same match and action
```

The Bundle already has a domain entry with the same `match` (csharp, go: `Match`; rust: `request_match`) and `action` (csharp, go: `Action`). The order of the items in the `match` lists doesn’t matter. The existing entry’s ID is in `error.details.domain_id`. What to do depends on your request:

* **You added an entry:** Use the existing one, which has the same effect.
* **You updated an entry:** That entry still allows or blocks what it did before. If the existing entry replaces it, delete the one that you tried to update.
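
To spot a duplicate before you send the request, compare `match` without regard to list order, as in this sketch. It assumes that each list holds values of one sortable type. The function names are hypothetical.

```python
from typing import Optional


# Hypothetical helper. Assumes each list holds values of one sortable type.
def normalize(match: dict) -> dict:
    """Sort each list so that order doesn't affect the comparison."""
    return {
        field: sorted(value) if isinstance(value, list) else value
        for field, value in match.items()
    }


# Hypothetical helper. Each existing entry has `match` and `action`.
def find_duplicate(existing: list[dict], new: dict) -> Optional[dict]:
    """Return an entry with the same match and action, if any."""
    wanted = normalize(new["match"])
    for entry in existing:
        if entry["action"] == new["action"] and normalize(entry["match"]) == wanted:
            return entry
    return None
```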

#### `domain_read_only`

```text wrap
the Bundle Domain is read-only
```

You tried to update or delete a [read-only entry](https://platform.claude.com/docs/en/manage-claude/claude-tag-api/domain-rules#read-only). Edit or remove the entry in claude.ai. If it isn’t listed there, ask your Anthropic account team.

#### `domain_limit_exceeded`

```text wrap
the bundle holds as many Bundle Domains as it can
```

The Bundle is at its [domain limit](https://platform.claude.com/docs/en/manage-claude/claude-tag-api/domain-rules#limits). Delete an entry first, or add the host to an existing entry that has the action, ports, methods, and paths that you want.

#### `credential_host_restricted` on a domain entry

```text wrap
match.hosts: a network rule of the organization that this API cannot change blocks requests to a host
```

You tried to [allow a host](https://platform.claude.com/docs/en/manage-claude/claude-tag-api/domains#allow), but your organization blocks it with an entry that the API can’t change. Examples are a read-only entry and an entry in one of the [Bundles that the API can’t change](https://platform.claude.com/docs/en/manage-claude/claude-tag-api/bundle-rules-and-limits#claude-ai-only).

Drop the host, or change the block entry in claude.ai. If it isn’t listed there, ask your Anthropic account team.

## Debugging tips

* **Check what applies:** [Read what applies in a channel](https://platform.claude.com/docs/en/manage-claude/claude-tag-api/audit#read-what-applies) to see each setting and where it comes from.
* **Check what changed:** The [Claude Tag Activity Feed events](https://platform.claude.com/docs/en/manage-claude/claude-tag-api/activity-feed-events) show which settings a change touched.
* **Quote the request ID:** When you contact support, include the `request_id` from the response body.
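
Logging one line for each failed request keeps the request ID at hand. In this minimal sketch, the fields come from the error shape on this page, and the function name and line format are hypothetical.

```python
# Hypothetical helper. `body` is the parsed JSON error response.
def failure_summary(status: int, body: dict) -> str:
    """Return one log line with the status, error code, and request ID."""
    error = body.get("error") or {}
    # Use "none" as a placeholder when a field is absent.
    code = (error.get("details") or {}).get("error_code", "none")
    request_id = body.get("request_id", "none")
    return f"status={status} code={code} request_id={request_id}"
```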

## Reference

<CardGroup cols={2}>
  <Card title="Claude Tag API rules and limits" icon="list" href="https://platform.claude.com/docs/en/manage-claude/claude-tag-api/rules-and-limits">
    Look up scopes, IDs, pagination, and rate limits
  </Card>

  <Card title="Claude Tag Bundle rules and limits" icon="stack" href="https://platform.claude.com/docs/en/manage-claude/claude-tag-api/bundle-rules-and-limits">
    Look up why a Bundle change is accepted or refused
  </Card>
</CardGroup>
