---
title: Claude Tag Activity Feed events
url: https://platform.claude.com/docs/en/manage-claude/claude-tag-api/activity-feed-events
description: The events that a Claude Tag change records and how to read their fields.
featureMetadata:
  status: beta
  betaHeader: experimental-claude-tag-2026-10-21
---

> **Beta:** The Claude Tag API is available to Claude Enterprise organizations only.

A change to Claude Tag records the same Activity Feed events whether it’s made with the [Claude Tag API](https://platform.claude.com/docs/en/manage-claude/claude-tag-api) or in claude.ai. A few changes, such as [replacing a secret](https://platform.claude.com/docs/en/manage-claude/claude-tag-api/activity-feed-events#replaced-secrets), are exceptions. [Query the Activity Feed](https://platform.claude.com/docs/en/manage-claude/compliance-activity-feed) once to find changes made in either place.

## When a change is recorded

The Activity Feed records a change while the [Compliance API](https://platform.claude.com/docs/en/manage-claude/compliance-api) is on for your organization. It records nothing for the following:

* Changes made before the Compliance API was first turned on or while it’s off
* `GET` requests
* Requests that change nothing, unless they [send a secret](https://platform.claude.com/docs/en/manage-claude/claude-tag-api/activity-feed-events#replaced-secrets)
* Requests refused before anything is stored

If a request to change a [Claude Tag Bundle](https://platform.claude.com/docs/en/manage-claude/claude-tag-api/bundles) returns `503`, the feed might not match what was stored:

* **Repositories:** The request can record an event whose [list of repository changes](https://platform.claude.com/docs/en/manage-claude/claude-tag-api/activity-feed-events#repository-changes) is empty.
* **Plugins:** The request might record no event.
* **Credentials and domain entries:** The request can record events even if nothing was stored.

To check, read the Bundle’s [repository lists](https://platform.claude.com/docs/en/manage-claude/claude-tag-bundle-repositories#read), [plugin list](https://platform.claude.com/docs/en/manage-claude/claude-tag-bundle-plugins#read), [credential list](https://platform.claude.com/docs/en/manage-claude/claude-tag-api/credentials#read), or [domain entries](https://platform.claude.com/docs/en/manage-claude/claude-tag-api/domains#read).

## Event types

In event names, an agent is a Slack channel or Slack workspace, and a proxy profile is a Bundle. A proxy rule is either a [domain entry](https://platform.claude.com/docs/en/manage-claude/claude-tag-api/domains) or the hosts and paths that get a [Bundle credential](https://platform.claude.com/docs/en/manage-claude/claude-tag-api/credentials).

| Event | Recorded when |
| ----- | ----- |
| `ccr_agent_created` | A channel or workspace is [set up](https://platform.claude.com/docs/en/manage-claude/claude-tag-api/channel-rules#set-up-and-ownership) |
| `ccr_agent_slack_binding_created` | A channel or workspace is set up and tied to its Slack IDs |
| `ccr_agent_updated` | A setting changes on a channel or workspace |
| `ccr_agent_deleted` | A channel or workspace is removed |
| `ccr_agent_proxy_profile_bound` | A Bundle is attached |
| `ccr_agent_proxy_profile_unbound` | A Bundle is detached |
| `ccr_agent_proxy_profile_updated` | A Bundle’s instructions, repositories, or plugins change |
| `ccr_agent_proxy_credential_created` | A credential is added |
| `ccr_agent_proxy_credential_updated` | A credential’s name, hosts, or `auth` change |
| `ccr_agent_proxy_credential_rotated` | A credential’s secret is replaced outside the API, as listed in [Replaced secrets](https://platform.claude.com/docs/en/manage-claude/claude-tag-api/activity-feed-events#replaced-secrets) |
| `ccr_agent_proxy_credential_deleted` | A credential is deleted |
| `ccr_agent_proxy_rule_created` | A domain entry or a credential is added |
| `ccr_agent_proxy_rule_updated` | A domain entry changes, or a credential’s hosts or paths change |
| `ccr_agent_proxy_rule_deleted` | A domain entry or a credential is deleted |

These rules also apply:

* A request that sets up a channel records both setup events. This includes a request that returns a [channel setup error](https://platform.claude.com/docs/en/manage-claude/claude-tag-api/troubleshooting#setup-settings-refused), because the request set up the channel before it returned the error.
* Attaching a Bundle with the API records only `ccr_agent_proxy_profile_bound`.
* Adding or deleting a credential, or changing its hosts, records both a credential event and a rule event.
* Removing a channel also detaches its Bundles, with no event for each Bundle. Treat `ccr_agent_deleted` as detaching them all.
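
The last rule matters if you rebuild Bundle attachments from the feed. The following is a minimal sketch, assuming each event is a flat dictionary with its name in a `type` key and that events are sorted oldest first. The function name is hypothetical. The `scope_id`, `profile_id`, and `agent_id` fields are described in [IDs in events](https://platform.claude.com/docs/en/manage-claude/claude-tag-api/activity-feed-events#ids-in-events).

```python
from collections import defaultdict


def attached_bundles(events):
    """Hypothetical helper: replay events into {agent ID: set of Bundle IDs}."""
    # Assumption: events are flat dicts, oldest first, named by a "type" key.
    attached = defaultdict(set)
    for event in events:
        kind = event["type"]
        if kind == "ccr_agent_proxy_profile_bound":
            attached[event["scope_id"]].add(event["profile_id"])
        elif kind == "ccr_agent_proxy_profile_unbound":
            attached[event["scope_id"]].discard(event["profile_id"])
        elif kind == "ccr_agent_deleted":
            # No unbound event is recorded per Bundle, so drop them all here.
            attached.pop(event["agent_id"], None)
    # Leave out agents that have no Bundles left.
    return {agent: bundles for agent, bundles in attached.items() if bundles}
```

The result covers only recorded changes, so it misses Bundles attached or detached while the Compliance API was off.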

For all of an event’s fields, see [Query compliance activities](https://platform.claude.com/docs/en/api/compliance/activities/list).

## IDs in events

In an event from the Claude Tag API, the actor is an `api_actor` with the `apikey_` ID of your [Enterprise Admin API key](https://platform.claude.com/docs/en/manage-claude/admin-api-keys).
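
A rough sketch of picking out the changes made with one key might look like this. It assumes the event has an `actor` object with `type` and `api_key_id` keys. Those key names and the function name are assumptions, so check them against the feed’s reference.

```python
def made_with_api_key(event, api_key_id):
    """Hypothetical helper: True if the given apikey_ ID made this change."""
    # Assumption: the key names "actor", "type", and "api_key_id".
    actor = event.get("actor") or {}
    return (
        actor.get("type") == "api_actor"
        and actor.get("api_key_id") == api_key_id
    )
```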

Events identify a channel or workspace by an agent ID, prefixed `cagt_`. No Claude Tag API response includes that ID. To match an agent ID to Slack’s own IDs, find its `ccr_agent_slack_binding_created` event, if the feed recorded one.
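
One way to do this lookup is to index the binding events once. This sketch assumes each event is a flat dictionary with its name in a `type` key, and the function name is hypothetical.

```python
def slack_ids_by_agent(events):
    """Hypothetical helper: map agent ID to (Slack team ID, channel ID or None)."""
    index = {}
    for event in events:
        # Assumption: the event name is in a "type" key.
        if event["type"] == "ccr_agent_slack_binding_created":
            # The channel ID is empty for a workspace, so store None instead.
            channel_id = event.get("slack_channel_id") or None
            index[event["agent_id"]] = (event["slack_team_id"], channel_id)
    return index
```

Look up agent IDs with `index.get(agent_id)`, because an agent has no entry if the feed didn’t record its binding event.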

Each `ccr_agent_proxy_` event on this page holds the Bundle’s `id` in `profile_id`, except for some [replaced secrets](https://platform.claude.com/docs/en/manage-claude/claude-tag-api/activity-feed-events#replaced-secrets). Events also hold these IDs:

| Event | IDs |
| ----- | ----- |
| `ccr_agent_created`, `ccr_agent_updated`, `ccr_agent_deleted` | The agent ID in `agent_id` |
| `ccr_agent_slack_binding_created` | The agent ID in `agent_id`, and Slack’s own IDs in `slack_team_id` and `slack_channel_id` (empty for a workspace) |
| `ccr_agent_proxy_profile_bound`, `ccr_agent_proxy_profile_unbound` | The agent ID in `scope_id` |
| `ccr_agent_proxy_credential_created`, `ccr_agent_proxy_credential_updated`, `ccr_agent_proxy_credential_deleted` | The credential’s `id` in `credential_id` |
| `ccr_agent_proxy_credential_rotated` | The credential’s `id` after the change in `credential_id`, and before it in `previous_credential_id` |
| Each `ccr_agent_proxy_rule_` event for a domain entry | The entry’s `id` in `rule_id` |
| `ccr_agent_proxy_rule_created` or `ccr_agent_proxy_rule_updated` for a credential | The credential’s `id` in `injected_credential_id` |
| `ccr_agent_proxy_rule_deleted` for a credential deleted with the API | The credential’s `id` in `cascade_trigger_credential_id` |

To match any other rule event to a credential, find the `ccr_agent_proxy_rule_created` event with the same `rule_id`, if the feed recorded one, and read its `injected_credential_id`. A domain entry’s event leaves that field unset. If a later `ccr_agent_proxy_credential_rotated` event has that ID in `previous_credential_id`, the credential’s new `id` is in that event’s `credential_id`.
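
These steps can be sketched as a single pass over the feed. The sketch assumes flat event dictionaries with a `type` key, sorted oldest first, and the function name is hypothetical.

```python
def credential_for_rule(rule_id, events):
    """Hypothetical helper: return the latest known credential ID, or None."""
    # Assumption: events are flat dicts, oldest first, named by a "type" key.
    credential_id = None
    for event in events:
        kind = event["type"]
        if credential_id is None:
            if (
                kind == "ccr_agent_proxy_rule_created"
                and event.get("rule_id") == rule_id
            ):
                credential_id = event.get("injected_credential_id") or None
                if credential_id is None:
                    return None  # A domain entry leaves the field unset.
        elif (
            kind == "ccr_agent_proxy_credential_rotated"
            and event.get("previous_credential_id") == credential_id
        ):
            # Follow the rotation. Later rotations chain from the new ID.
            credential_id = event["credential_id"]
    return credential_id
```

A result of `None` means that the rule belongs to a domain entry or that the feed has no creation event for it.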

## Setting changes

The `updated_fields` field of `ccr_agent_updated` lists the [Claude Tag settings](https://platform.claude.com/docs/en/manage-claude/claude-tag-api/setting-values#settings) that changed, using the feed’s own names.

| Setting | Name in `updated_fields` |
| ----- | ----- |
| `enabled` | `slackbot_version` |
| `instructions` | `system_prompt_addendum` |
| `model` | `default_model` |
| `environment_id` | `default_environment_id` |
| `guest_policy` | `guest_policy` |
| `reply_mode` | Both `self_sleep` and `wake_level` on every change |

### The `is_virtual` name

`updated_fields` can hold `is_virtual` alongside the changed settings, although `is_virtual` isn’t the name of a setting. It means that nobody had stored a setting on, or attached a Bundle to, that channel or workspace before your API request. It appears for the following:

* A channel that had no settings when it was set up, for example, by Claude’s first use, a person adding Claude, or the API
* A workspace in which Claude was never used, unless connecting its Enterprise Grid set it up

For `is_virtual`, these don’t count as stored settings:

* The starting model of a code channel (a channel started from another channel)
* A reply mode that a person chose in Slack, even when a read returns it
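
The following minimal sketch converts the feed’s names back to setting names and reports `is_virtual` separately. It assumes `updated_fields` is a list of strings at the top level of the event. The constant and function names are hypothetical.

```python
# Hypothetical lookup built from the table of setting names.
FEED_NAME_TO_SETTING = {
    "slackbot_version": "enabled",
    "system_prompt_addendum": "instructions",
    "default_model": "model",
    "default_environment_id": "environment_id",
    "guest_policy": "guest_policy",
    "self_sleep": "reply_mode",
    "wake_level": "reply_mode",
}


def read_setting_change(event):
    """Return (sorted setting names, whether is_virtual was present)."""
    # Assumption: updated_fields is a top-level list of strings.
    names = event.get("updated_fields") or []
    # A set collapses self_sleep and wake_level into one reply_mode entry.
    # Names missing from the lookup pass through unchanged.
    settings = {
        FEED_NAME_TO_SETTING.get(name, name)
        for name in names
        if name != "is_virtual"
    }
    return sorted(settings), "is_virtual" in names
```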

## Bundle changes

`ccr_agent_proxy_profile_updated` also uses `updated_fields` to list what changed.

| Part of the Bundle | Name in `updated_fields` |
| ----- | ----- |
| Instructions | `system_prompt_addendum` |
| Repositories | `github_installation_permissions` |
| Plugins | `plugin_ids` |

The event doesn’t hold the text of the instructions.

### Repository changes

The event’s `github_access_changes` field has one item for each GitHub organization whose access changed. An item’s fields include these:

| Fields | What they hold |
| ----- | ----- |
| `repos_added`, `repos_removed` | Names of repositories that gained or lost write access |
| `repo_ids_added`, `repo_ids_removed` | GitHub IDs of those repositories |
| `repos_truncated` | `true` when a long list of write access changes was cut |
| `read_only_repo_ids_added`, `read_only_repo_ids_removed` | GitHub IDs of repositories that became or stopped being read-only |
| `read_only_repo_ids_truncated` | `true` when a long list of read-only changes was cut |

Rely on the IDs because a name can be out of date.

When a change adds or removes an [`owner/*` entry](https://platform.claude.com/docs/en/manage-claude/claude-tag-api/bundle-rules-and-limits#entry-forms), the item doesn’t list the repositories that gained or lost write access. Read `access_mode` and `previous_access_mode` instead. In both fields, the value `all` means `owner/*`.

Removed repositories appear only by ID in these cases:

* The change used the API, and your organization stores data outside the US.
* Your organization uses, might use, or couldn’t be checked for a [customer-managed encryption key](https://platform.claude.com/docs/en/manage-claude/cmek).
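
A sketch of reading one item of `github_access_changes` by these rules follows. It uses IDs only and flags items whose lists might not tell the whole story. When an item doesn’t include `read_only_repo_count`, `read_only_repo_ids_removed` is empty and `read_only_repo_ids_truncated` is not included, so the sketch flags that item too. The function name and the keys of the returned dictionary are hypothetical.

```python
def summarize_repo_access(item):
    """Hypothetical helper: summarize one github_access_changes item by ID."""
    has_previous = item.get("previous_access_mode") is not None
    is_all = item.get("access_mode") == "all"
    was_all = item.get("previous_access_mode") == "all"
    wildcard = None
    if has_previous and is_all and not was_all:
        wildcard = "added"  # An owner/* entry was added.
    elif was_all and not is_all:
        wildcard = "removed"  # An owner/* entry was removed.

    truncated = bool(
        item.get("repos_truncated") or item.get("read_only_repo_ids_truncated")
    )
    # Without read_only_repo_count, read_only_repo_ids_removed is empty and
    # read_only_repo_ids_truncated is not included.
    read_only_unknown = item.get("read_only_repo_count") is None
    return {
        "wildcard": wildcard,
        "write_added": item.get("repo_ids_added") or [],
        "write_removed": item.get("repo_ids_removed") or [],
        "read_only_added": item.get("read_only_repo_ids_added") or [],
        "read_only_removed": item.get("read_only_repo_ids_removed") or [],
        # The lists might be partial if they were cut, if read_only_repo_count
        # is missing, or if owner/* changed.
        "lists_partial": truncated or read_only_unknown or wildcard is not None,
    }
```

When `lists_partial` is `True`, read the Bundle’s repository lists to see its current entries.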

### Plugin changes

The event’s `plugin_ids_added` and `plugin_ids_removed` fields each list up to 100 plugins. `plugin_ids_incomplete` is `true` when the lists might leave some plugins out, as in these cases:

* A list was cut at 100 plugins.
* An entry removed from the Bundle wasn’t a valid plugin ID.
* Your organization uses a customer-managed encryption key or couldn’t be checked for one. Both lists can then be empty.

An event with no `plugin_ids_incomplete` value doesn’t name the plugins that changed.
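
In practice, `plugin_ids_incomplete` has three cases to handle: `true`, `false`, and no value. This sketch assumes that “no value” arrives as a missing key or `null`, and that `false` means the lists are complete. The function name and status strings are hypothetical.

```python
def read_plugin_changes(event):
    """Hypothetical helper: return (status, added plugins, removed plugins)."""
    incomplete = event.get("plugin_ids_incomplete")
    # Assumption: "no value" is a missing key or null. Compare with None,
    # because False is a separate case.
    if incomplete is None:
        return "unnamed", [], []
    # Assumption: False means the two lists are complete.
    status = "partial" if incomplete else "complete"
    added = event.get("plugin_ids_added") or []
    removed = event.get("plugin_ids_removed") or []
    return status, added, removed
```

For a `partial` or `unnamed` status, read the Bundle’s plugin list to see its current plugins.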

## Credential and domain entry changes

No credential event or rule event holds a secret or the text of a path prefix or path pattern.

If your organization uses a customer-managed encryption key or couldn’t be checked for one, these events leave out details of the change. They keep their IDs, but fields such as `updated_fields`, `hosts`, and `methods` are empty, whatever the change was.

### Credential changes

`ccr_agent_proxy_credential_updated` uses `updated_fields` to list what changed.

| Credential field | Name in `updated_fields` |
| ----- | ----- |
| `display_name` | `display_name` |
| `allowed_hosts` | `host_constraint` |
| `auth` | `auth` |

A change to `path_prefixes` alone records only `ccr_agent_proxy_rule_updated`.
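
Because `updated_fields` is empty when the feed leaves out details, an empty list doesn’t show that nothing changed. The following minimal sketch keeps that case separate. It assumes `updated_fields` is a top-level list of strings, and the constant and function names are hypothetical.

```python
# Hypothetical lookup built from the table of credential fields.
FEED_NAME_TO_CREDENTIAL_FIELD = {
    "display_name": "display_name",
    "host_constraint": "allowed_hosts",
    "auth": "auth",
}


def changed_credential_fields(event):
    """Return the changed credential fields, or None if the event names none."""
    # Assumption: updated_fields is a top-level list of strings.
    names = event.get("updated_fields") or []
    if not names:
        return None  # The details might have been left out of the event.
    # Names missing from the lookup pass through unchanged.
    return [FEED_NAME_TO_CREDENTIAL_FIELD.get(name, name) for name in names]
```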

A person can submit a credential for approval through a [setup link](https://claude.com/docs/claude-tag/admins/add-connections#send-a-setup-link-to-another-admin) in claude.ai, which also records these events:

* **Submitted:** `ccr_agent_proxy_provisioning_link_submitted`
* **Approved:** `ccr_agent_proxy_provisioning_link_enabled`
* **Rejected:** `ccr_agent_proxy_provisioning_credential_rejected`

### Replaced secrets

The event for a replaced secret depends on what replaced it:

* **A request to the Claude Tag API:** The feed records `ccr_agent_proxy_credential_updated`, and the credential keeps its `id`.
* **A person who entered a secret in claude.ai:** The feed records `ccr_agent_proxy_credential_rotated`, and the credential gets a new `id`.
* **A sign-in or automatic renewal for an `oauth2_authorization_code` credential:** The feed records `ccr_agent_proxy_credential_rotated` with no Bundle ID, and the credential keeps its `id`.
* **A sign-in for an `mcp_oauth` credential:** The feed records that one credential was created and another was deleted.
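
Two of these cases record the same event, so telling them apart depends on the IDs. The following sketch infers the likely source of a `ccr_agent_proxy_credential_rotated` event. It assumes that a missing Bundle ID arrives as an absent or empty `profile_id`. The function name and return values are hypothetical.

```python
def rotation_source(event):
    """Hypothetical helper: infer what caused a credential_rotated event."""
    # Assumption: "no Bundle ID" is an absent or empty profile_id.
    if not event.get("profile_id"):
        return "oauth2_sign_in_or_renewal"
    previous_id = event.get("previous_credential_id")
    # A secret entered in claude.ai gives the credential a new ID.
    if previous_id and previous_id != event.get("credential_id"):
        return "entered_in_claude_ai"
    return "unknown"
```

The sketch doesn’t cover API requests or `mcp_oauth` sign-ins, because those record other events.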

### Domain entry changes

`ccr_agent_proxy_rule_created` and `ccr_agent_proxy_rule_updated` describe a domain entry as it is after the change. To see what changed, compare the event with the previous event that has the same `rule_id`. A credential’s rule events have the same fields.

| Event field | What it holds |
| ----- | ----- |
| `hosts` | The entry’s hosts |
| `ports`, `methods` | The entry’s ports and methods (empty if it matches all of them) |
| `hosts_truncated`, `ports_truncated` | `true` when a long list was cut |
| `path_pattern_count` | The number of path patterns |
| `action` | `allow` for an allow entry, `deny` for a block entry, or `require_approval` for an entry that requires approval |

Comparing events doesn’t show an edit to the text of a path pattern or path prefix. For the current text, [read the domain entry](https://platform.claude.com/docs/en/manage-claude/claude-tag-api/domains#read) or [read the credential](https://platform.claude.com/docs/en/manage-claude/claude-tag-api/credentials#read). A [read-only credential’s paths](https://platform.claude.com/docs/en/manage-claude/claude-tag-api/credential-rules#read-only) appear only in claude.ai.
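
The comparison of rule events can be sketched as follows. The sketch assumes flat event dictionaries with a `type` key, sorted oldest first, and it assumes that the order of items in `hosts`, `ports`, and `methods` doesn’t matter. The constant and function names are hypothetical.

```python
RULE_EVENTS = ("ccr_agent_proxy_rule_created", "ccr_agent_proxy_rule_updated")
COMPARED_FIELDS = ("hosts", "ports", "methods", "path_pattern_count", "action")
TRUNCATION_FLAGS = ("hosts_truncated", "ports_truncated")


def normalize(value):
    # Assumption: list order carries no meaning, so sort before comparing.
    return sorted(value, key=str) if isinstance(value, list) else value


def rule_changes(events):
    """Hypothetical helper: yield (rule ID, {field: (old, new)}, truncated)."""
    # Assumption: events are flat dicts, oldest first, named by a "type" key.
    latest = {}
    for event in events:
        if event["type"] not in RULE_EVENTS:
            continue
        rule_id = event["rule_id"]
        previous = latest.get(rule_id)
        latest[rule_id] = event
        if previous is None:
            continue  # First event seen for this rule: nothing to compare.
        changed = {
            field: (previous.get(field), event.get(field))
            for field in COMPARED_FIELDS
            if normalize(previous.get(field)) != normalize(event.get(field))
        }
        # A cut list in either event makes the comparison unreliable.
        truncated = any(
            e.get(flag) for e in (previous, event) for flag in TRUNCATION_FLAGS
        )
        yield rule_id, changed, truncated
```

An empty dictionary of changes can mean that only the text of a path pattern or path prefix changed, or that the feed left out the details.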