---
title: Claude Tag API rules and limits
url: https://platform.claude.com/docs/en/manage-claude/claude-tag-api/rules-and-limits
description: "Rules that apply across Claude Tag API endpoints: scopes, headers, tasks that stay in claude.ai, IDs, repeated changes, pagination, rate limits, and unrecognized values."
featureMetadata:
  status: beta
  betaHeader: experimental-claude-tag-2026-10-21
---

> **Beta:** The Claude Tag API is available to Claude Enterprise organizations only.

## Keys and scopes

The [Claude Tag API](https://platform.claude.com/docs/en/manage-claude/claude-tag-api) takes an [Enterprise Admin API key](https://platform.claude.com/docs/en/manage-claude/admin-api-keys#create-a-key-for-a-claude-enterprise-organization) with one or both of these scopes. No other scope grants access. The samples read the key from `ANTHROPIC_API_KEY`.

| Scope | Grants |
| ----- | ----- |
| `read:claude_tag` | Every `GET` endpoint |
| `write:claude_tag` | Every `POST` and `DELETE` endpoint |

The `write:claude_tag` scope doesn’t grant reads. The response to a change still includes the changed resource, even for a key that has only that scope.
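
Because the scope depends only on the HTTP method, you can work out what a key needs from the methods your script uses. This minimal sketch assumes nothing beyond the table; `required_scopes` is a hypothetical helper, not part of the SDK.

```python
# Scope that each HTTP method needs, from the scopes table.
SCOPE_BY_METHOD = {
    "GET": "read:claude_tag",
    "POST": "write:claude_tag",
    "DELETE": "write:claude_tag",
}


def required_scopes(methods: list[str]) -> list[str]:
    """Hypothetical helper: the scopes a key needs to call these methods."""
    return sorted({SCOPE_BY_METHOD[method.upper()] for method in methods})


# A script that reads a resource and then changes it needs both scopes.
print(required_scopes(["GET", "POST"]))  # ['read:claude_tag', 'write:claude_tag']
```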

Your primary owner creates the key on the [API settings](https://claude.ai/admin-settings/api-access) page, at **Organization settings > API** in claude.ai. A key created in the Claude Console doesn’t work.

The key must belong to your Claude Enterprise organization as a whole. Every request acts on the key’s organization, so no request specifies an organization.

## Clients and headers

The SDK exposes the endpoints under `client.beta.organization.claude_tag` (typescript: `client.beta.organization.claudeTag`; csharp, go: `client.Beta.Organization.ClaudeTag`; java: `client.beta().organization().claudeTag()`; php: `$client->beta->organization->claudeTag`; rust: `client.beta().organization().claude_tag()`). The [`ant` CLI](https://platform.claude.com/docs/en/cli-sdks-libraries/cli/quickstart) exposes them under `ant beta:organization:claude-tag`. The SDK and the CLI both send the `anthropic-version` and `anthropic-beta` headers for you.

A cURL request carries these headers:

| Header | Value | Sent on |
| ----- | ----- | ----- |
| `x-api-key` | Your key | Every request |
| `anthropic-version` | `2026-10-21` | Every request |
| `anthropic-beta` | `experimental-claude-tag-2026-10-21` | Every request |
| `content-type` | `application/json` | A request with a JSON body |

Without the beta header, [every request returns `404`](https://platform.claude.com/docs/en/manage-claude/claude-tag-api/troubleshooting#every-request-404), as if the endpoint didn’t exist. For the values that `anthropic-version` takes, see [API versions](https://platform.claude.com/docs/en/api/versioning).

The API ignores the `anthropic-workspace-id` header, because nothing in Claude Tag belongs to a Claude Platform workspace.
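
If you call the API with a plain HTTP client instead of the SDK, you set these headers yourself. This is a minimal sketch that uses only the values in the headers table; `build_headers` is a hypothetical helper.

```python
def build_headers(api_key: str, has_json_body: bool = False) -> dict[str, str]:
    """Hypothetical helper: headers for one Claude Tag API request."""
    headers = {
        "x-api-key": api_key,
        "anthropic-version": "2026-10-21",
        # Without this header, every request returns 404.
        "anthropic-beta": "experimental-claude-tag-2026-10-21",
    }
    if has_json_body:
        # Sent only on a request that has a JSON body.
        headers["content-type"] = "application/json"
    return headers
```

For example, pass the value of `ANTHROPIC_API_KEY` as `api_key`, and set `has_json_body=True` on a `POST` that sends JSON.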

## What stays in claude.ai

Claude Tag is a claude.ai product, unrelated to the Claude Console and to Claude Platform organizations, workspaces, and API usage.

The Claude Tag API manages Claude Tag in Slack. Some tasks stay in claude.ai, including these:

* Connect or disconnect a Slack workspace or [Enterprise Grid](https://platform.claude.com/docs/en/manage-claude/claude-tag-api/channel-rules#enterprise-grid)
* Change your organization’s Slack defaults (the **Slack** page in Claude Tag settings)
* Delete a [Claude Tag Bundle](https://platform.claude.com/docs/en/manage-claude/claude-tag-api/bundles)
* Manage Claude Tag spend limits
* Change a Claude Tag setting that isn’t one of the [API’s six settings](https://platform.claude.com/docs/en/manage-claude/claude-tag-api/setting-values#settings)

## IDs

`slack_channel_id` (java: `slackChannelId`; php: `slackChannelID`; csharp, go: `SlackChannelID`) and `slack_workspace_id` (java: `slackWorkspaceId`; php: `slackWorkspaceID`; csharp, go: `SlackWorkspaceID`) each have two meanings:

* **In a query parameter:** It’s Slack’s own ID.
* **In a request body or a response:** It’s the `id` that this API issues.

In a body or a response, Slack’s own IDs are always under `slack`. Slack’s API calls a workspace a team, so its workspace ID is the team ID. A Claude Platform workspace’s ID, which starts with `wrkspc_`, is unrelated.

| ID | Starts with | Appears in |
| ----- | ----- | ----- |
| This API’s channel ID | `slch_` | `id` on a channel, `slack_channel_id` in bodies and responses |
| This API’s workspace ID | `slws_` | `id` on a workspace, `slack_workspace_id` in bodies and responses |
| Bundle | `capp_` | `id` on a Bundle, `{bundle_id}` in paths |
| [Bundle target](https://platform.claude.com/docs/en/manage-claude/claude-tag-api/bundles#how) | `btgt_` | `id` on a Bundle target, `{target_id}` in paths |
| [Bundle credential](https://platform.claude.com/docs/en/manage-claude/claude-tag-api/credentials) | `apc_` | `id` on a credential, `{credential_id}` in paths |
| [Domain entry](https://platform.claude.com/docs/en/manage-claude/claude-tag-api/domains) | `apr_` | `id` on a domain entry, `{domain_id}` in paths |
| Slack’s own workspace ID | `T`, or `E` for a Grid | `slack.workspace_id`, the `slack_workspace_id` query parameter |
| Slack’s own channel ID | `C` or `G` | `slack.channel_id`, the `slack_channel_id` query parameter |
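
The same field name takes a different ID depending on where you send it. This sketch shows both cases for one channel. The ID values `slch_example` and `C01EXAMPLE` are placeholders, the two helpers are hypothetical, and the channel object is trimmed to the fields in the table, on the assumption that a channel carries both Slack IDs under `slack`.

```python
from urllib.parse import urlencode

# Assumed, trimmed shape of a channel. The ID values are placeholders.
channel = {
    "id": "slch_example",
    "slack": {"workspace_id": "T01ABCD2EFG", "channel_id": "C01EXAMPLE"},
}


def query_string(channel: dict) -> str:
    """Hypothetical helper: query parameters take Slack's own IDs."""
    return urlencode(
        {
            "slack_workspace_id": channel["slack"]["workspace_id"],
            "slack_channel_id": channel["slack"]["channel_id"],
        }
    )


def body_field(channel: dict) -> dict[str, str]:
    """Hypothetical helper: a request body takes the id that this API issues."""
    return {"slack_channel_id": channel["id"]}


print(query_string(channel))  # slack_workspace_id=T01ABCD2EFG&slack_channel_id=C01EXAMPLE
print(body_field(channel))  # {'slack_channel_id': 'slch_example'}
```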

### Invalid and unknown IDs

An `id` that isn’t a valid identifier of its kind returns `400`. A valid one returns `404` in these cases:

* **Channel or workspace:** It doesn’t name one of your organization’s channels or workspaces.
* **Bundle:** It doesn’t exist or belongs to another organization. A well-formed request gets this `404` even if it has other errors.
* **Bundle target:** It belongs to another Bundle, was detached, or names a channel or workspace that is no longer [set up in Claude Tag](https://platform.claude.com/docs/en/manage-claude/claude-tag-api/channel-rules#set-up-and-ownership).
* **Credential or domain entry:** The Bundle in the path doesn’t hold it.

Slack’s own ID in a query parameter or under `slack` in a request body returns `400` in these cases:

* It starts with the wrong letter, as this API’s `slch_` and `slws_` IDs do.
* It has anything other than capital letters and digits after its first letter.
* It’s longer than 32 characters.
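
You can apply the same three rules before you send a request. This is a minimal sketch, assuming the starting letters in the ID table; `looks_like_slack_id` is a hypothetical helper, and passing it doesn’t mean the ID exists.

```python
import re

# One starting letter, then up to 31 capital letters or digits (32 in total).
SLACK_ID_PATTERNS = {
    "workspace": re.compile(r"[TE][A-Z0-9]{0,31}"),
    "channel": re.compile(r"[CG][A-Z0-9]{0,31}"),
}


def looks_like_slack_id(kind: str, value: str) -> bool:
    """Hypothetical helper: False if the value breaks one of the three rules."""
    return SLACK_ID_PATTERNS[kind].fullmatch(value) is not None


print(looks_like_slack_id("workspace", "T01ABCD2EFG"))  # True
print(looks_like_slack_id("channel", "slch_example"))  # False
```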

## Repeated and overlapping changes

No endpoint takes an `Idempotency-Key`. Repeating a request to create a Bundle creates a second Bundle. If that request times out or returns a `5xx` error, wait briefly and [list your Bundles](https://platform.claude.com/docs/en/manage-claude/claude-tag-api/bundles#list-bundles) before you resend it.
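
One way to apply that check is sketched here. Every name in it is hypothetical: you supply `create` and `list_bundles` around your own client, raise `UncertainResult` on a timeout or `5xx`, and supply `is_mine` to recognize the Bundle you tried to create. The number of attempts and the wait are arbitrary choices.

```python
import time
from typing import Callable, Iterable


class UncertainResult(Exception):
    """Hypothetical: create() timed out or got a 5xx response."""


def create_bundle_once(
    create: Callable[[], dict],
    list_bundles: Callable[[], Iterable[dict]],
    is_mine: Callable[[dict], bool],
    attempts: int = 3,  # arbitrary choice
    wait_seconds: float = 5.0,  # arbitrary choice
    sleep: Callable[[float], None] = time.sleep,
) -> dict:
    """Resend the create request only if no matching Bundle exists yet."""
    for _ in range(attempts):
        try:
            return create()
        except UncertainResult:
            sleep(wait_seconds)
            # The failed request may still have created the Bundle.
            for bundle in list_bundles():
                if is_mine(bundle):
                    return bundle
    raise RuntimeError("Bundle creation could not be confirmed")
```

The check helps only if `create` sends exactly one request, so turn off any automatic retries in your client for that call.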

Every change other than creating a Bundle is safe to repeat:

* A repeated request leaves the resource as the first one left it. For example, attaching a Bundle again returns `200` with the existing Bundle target.
* Adding the same credential or domain entry again adds no duplicate. It returns `409` with [`credential_already_exists`](https://platform.claude.com/docs/en/manage-claude/claude-tag-api/troubleshooting#credential-already-exists) or [`domain_already_exists`](https://platform.claude.com/docs/en/manage-claude/claude-tag-api/troubleshooting#domain-already-exists).
* A request that alters nothing writes nothing, unless it sends a credential’s secret. A request that sends a secret always updates the credential’s `updated_at` (java, php: `updatedAt`; csharp, go: `UpdatedAt`).
* A repeated `DELETE` returns `404` because the resource is already gone. A [credential’s ID also returns `404`](https://platform.claude.com/docs/en/manage-claude/claude-tag-api/troubleshooting#credential-id-404) after a person replaces its secret in claude.ai.
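
So when you resend an identical request, some error responses mean the first attempt already worked. This sketch assumes the two `already_exists` values arrive in `error.details.error_code`; `retry_reached_goal` is a hypothetical helper.

```python
ALREADY_EXISTS = {"credential_already_exists", "domain_already_exists"}


def retry_reached_goal(method: str, status: int, body: dict) -> bool:
    """Hypothetical helper: did a resent, identical request end in the wanted state?"""
    if 200 <= status < 300:
        return True
    if status == 409:
        # Assumption: these values arrive in error.details.error_code.
        details = (body.get("error") or {}).get("details") or {}
        return details.get("error_code") in ALREADY_EXISTS
    # A repeated DELETE returns 404 because the resource is already gone.
    return method == "DELETE" and status == 404
```

For a credential, treat a `404` with more care, because the ID may have stopped working after a person replaced the secret rather than because your `DELETE` succeeded.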

When two callers change the same setting or the same [Bundle’s instructions](https://platform.claude.com/docs/en/manage-claude/claude-tag-api/bundles#instructions), the result depends on timing:

* **One after the other:** The last write wins. No request takes a precondition, so your write replaces a change made since your read.
* **While your request runs:** Your request can return a [`409` conflict error](https://platform.claude.com/docs/en/manage-claude/claude-tag-api/troubleshooting#409).
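
One possible way to handle both cases is to read just before each write and start over on a conflict. This is a sketch, assuming that rereading and retrying suits your change; `read`, `write`, `modify`, and `Conflict` are hypothetical stand-ins for your own client code.

```python
from typing import Callable, TypeVar

T = TypeVar("T")


class Conflict(Exception):
    """Hypothetical: write() got a 409 conflict error."""


def update_with_reread(
    read: Callable[[], T],
    write: Callable[[T], T],
    modify: Callable[[T], T],
    attempts: int = 3,  # arbitrary choice
) -> T:
    """Apply modify() to the latest value, and start over after a conflict."""
    for _ in range(attempts - 1):
        try:
            return write(modify(read()))
        except Conflict:
            continue  # read again so the next write builds on the newer value
    # Last attempt: let a Conflict reach the caller.
    return write(modify(read()))
```

Reading right before the write shortens the window in which you can overwrite someone else’s change, but it can’t close it without a precondition.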

## Pagination

Every list is ordered newest first by `created_at` (java, php: `createdAt`; csharp, go: `CreatedAt`), and no other order is available.

`limit` (csharp, go: `Limit`) sets the page size. It defaults to 20, and a value outside 1–100 returns `400` on every list.

While more pages remain, a response includes a cursor in its `next_page` JSON field. To get the rest, follow these rules:

* Pass the cursor unchanged as `page` (csharp, go: `Page`) on the next request.
* Keep the other query parameters unchanged. Changing `include_inherited` (java, php: `includeInherited`; csharp, go: `IncludeInherited`), which selects [stored or inherited values](https://platform.claude.com/docs/en/manage-claude/claude-tag-api/setting-values#stored-and-inherited), returns `400`.
* Repeat until a response has no cursor, which appears as `"next_page": null` in the JSON.
* Don’t stop at a short page. A page of channels can hold fewer channels than the limit, or none, and still have a cursor.
* Don’t parse, modify, or construct cursors.
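
The rules above can be sketched as a loop. `iter_items` and `fetch` are hypothetical, the cursors and IDs are placeholders, and the sketch assumes each page’s items are under a `data` field.

```python
from typing import Callable, Iterator


def iter_items(fetch: Callable[[dict], dict], params: dict) -> Iterator[dict]:
    """Hypothetical helper: yield every item across all pages."""
    query = dict(params)
    while True:
        response = fetch(query)
        yield from response["data"]  # assumption: items are under "data"
        cursor = response.get("next_page")
        if cursor is None:  # only a missing cursor ends the loop
            return
        # Keep the other parameters and pass the cursor unchanged.
        query = {**params, "page": cursor}


# Placeholder responses keyed by cursor. The middle page is empty but has a cursor.
PAGES = {
    None: {"data": [{"id": "slch_a"}], "next_page": "cursor_1"},
    "cursor_1": {"data": [], "next_page": "cursor_2"},
    "cursor_2": {"data": [{"id": "slch_b"}], "next_page": None},
}

items = iter_items(
    lambda query: PAGES[query.get("page")],
    {"slack_workspace_id": "T01ABCD2EFG"},
)
print([item["id"] for item in items])  # ['slch_a', 'slch_b']
```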

The SDK’s [auto-paginating iterator](https://platform.claude.com/docs/en/api/overview#pagination) and the CLI request more pages for you, so the limit doesn’t cap the total number of results. With cURL or the CLI’s `--format raw`, request each page yourself.

This sample pages through a workspace’s channels, using Slack’s own ID for the workspace:

<CodeGroup>
  ```bash cURL
  # First page
  curl "https://api.anthropic.com/v1/organizations/claude_tag/slack_channels?slack_workspace_id=T01ABCD2EFG" \
    -H "x-api-key: $ANTHROPIC_API_KEY" \
    -H "anthropic-version: 2026-10-21" \
    -H "anthropic-beta: experimental-claude-tag-2026-10-21"

  # Next page: set page to the previous response's next_page
  curl "https://api.anthropic.com/v1/organizations/claude_tag/slack_channels?slack_workspace_id=T01ABCD2EFG&page=page_xK9f2LqT7vNw3pRzBd8sHy" \
    -H "x-api-key: $ANTHROPIC_API_KEY" \
    -H "anthropic-version: 2026-10-21" \
    -H "anthropic-beta: experimental-claude-tag-2026-10-21"
  ```

  ```bash CLI
  ant beta:organization:claude-tag:slack-channels list \
    --slack-workspace-id T01ABCD2EFG
  ```

  ```python Python
  import anthropic

  client = anthropic.Anthropic()

  channels = client.beta.organization.claude_tag.slack_channels.list(
      slack_workspace_id="T01ABCD2EFG"
  )

  # Automatically fetches more pages as needed.
  for channel in channels:
      print(f"{channel.id}: {channel.slack.channel_id}")
  ```

  ```typescript TypeScript
  import Anthropic from "@anthropic-ai/sdk";

  const client = new Anthropic();

  const channels = await client.beta.organization.claudeTag.slackChannels.list({
    slack_workspace_id: "T01ABCD2EFG"
  });

  // Automatically fetches more pages as needed.
  for await (const channel of channels) {
    console.log(`${channel.id}: ${channel.slack.channel_id}`);
  }
  ```

  ```csharp C#
  using System;
  using Anthropic;

  AnthropicClient client = new();

  var page = await client.Beta.Organization.ClaudeTag.SlackChannels.List(
      new() { SlackWorkspaceID = "T01ABCD2EFG" }
  );

  await foreach (var channel in page.Paginate())
  {
      Console.WriteLine($"{channel.ID}: {channel.Slack.ChannelID}");
  }
  ```

  ```go Go
  package main

  import (
  	"context"
  	"fmt"
  	"log"

  	"github.com/anthropics/anthropic-sdk-go/v2"
  )

  func main() {
  	client := anthropic.NewClient()

  	channels := client.Beta.Organization.ClaudeTag.SlackChannels.ListAutoPaging(
  		context.Background(),
  		anthropic.BetaOrganizationClaudeTagSlackChannelListParams{
  			SlackWorkspaceID: "T01ABCD2EFG",
  		},
  	)

  	// Automatically fetches more pages as needed.
  	for channels.Next() {
  		channel := channels.Current()
  		fmt.Printf("%s: %s\n", channel.ID, channel.Slack.ChannelID)
  	}
  	if err := channels.Err(); err != nil {
  		log.Fatal(err)
  	}
  }
  ```

  ```java Java
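  import com.anthropic.client.AnthropicClient;
  import com.anthropic.client.okhttp.AnthropicOkHttpClient;
  import com.anthropic.models.beta.organization.claudetag.slackchannels.SlackChannelListParams;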

  void main() {
      AnthropicClient client = AnthropicOkHttpClient.fromEnv();

      var params = SlackChannelListParams.builder()
          .slackWorkspaceId("T01ABCD2EFG")
          .build();
      var channels = client.beta().organization().claudeTag().slackChannels().list(params);

      for (var channel : channels.autoPager()) {
          IO.println(channel.id() + ": " + channel.slack().channelId());
      }
  }
  ```

  ```php PHP
  use Anthropic\Client;

  $client = new Client();

  $channels = $client->beta->organization->claudeTag->slackChannels->list(
      slackWorkspaceID: 'T01ABCD2EFG',
  );

  // Automatically fetches more pages as needed.
  foreach ($channels->pagingEachItem() as $channel) {
      echo "{$channel->id}: {$channel->slack->channelID}\n";
  }
  ```

  ```ruby Ruby
  require "anthropic"

  client = Anthropic::Client.new

  page = client.beta.organization.claude_tag.slack_channels.list(slack_workspace_id: "T01ABCD2EFG")

  page.auto_paging_each do |channel|
    puts "#{channel.id}: #{channel.slack.channel_id}"
  end
  ```

  ```rust Rust
  // cargo add anthropic --features admin
  let client = Client::from_env()?;

  let params = SlackChannelListParams::new("T01ABCD2EFG");
  let mut channels = client
      .beta()
      .organization()
      .claude_tag()
      .slack_channels()
      .list(params)
      .auto_pager();

  // Automatically fetches more pages as needed.
  while let Some(channel) = channels.try_next().await? {
      println!("{}: {}", channel.id, channel.slack.channel_id);
  }
  ```
</CodeGroup>

If you add `slack_channel_id` (java: `slackChannelId`; php: `slackChannelID`; csharp, go: `SlackChannelID`), the list request [looks up one channel](https://platform.claude.com/docs/en/manage-claude/claude-tag-api/channel-rules#lookups) and doesn’t page. It ignores the cursor and any valid limit, and its response has no cursor.

## Rate limits

Each organization has two budgets, and all of its keys share both. They’re separate from the organization’s other Admin API limits. Each budget allows a burst, then refills at a steady rate.

| Limit | Value | At the limit |
| ----- | ----- | ----- |
| Reads (every `GET`) | Burst of 120, then 2 per second | `429 Too Many Requests` |
| Changes (every `POST` and `DELETE`) | Burst of 60, then 1 per second | `429 Too Many Requests` |
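
To estimate how long a batch job takes, you can treat each budget as a token bucket. That model is an assumption based on the table, as are a full budget at the start and no other traffic from your organization’s keys; `min_seconds` is a hypothetical helper.

```python
# (burst, refill per second) for each budget, from the table.
BUDGETS = {"reads": (120, 2), "changes": (60, 1)}


def min_seconds(budget: str, requests: int) -> float:
    """Hypothetical helper: rough lower bound on the time to send these requests.

    Assumes a token bucket that starts full and that no other key is using.
    """
    burst, per_second = BUDGETS[budget]
    # The burst goes out at once. The rest waits for the refill.
    return max(0, requests - burst) / per_second


print(min_seconds("reads", 500))  # 190.0
print(min_seconds("changes", 500))  # 440.0
```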

A request to set up a channel can also return `429` because of Slack’s own rate limits. After any `429`, wait for the number of seconds in the `retry-after` header and then resend the request.
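
A minimal sketch of that retry follows. `send` is a hypothetical function that makes one request and returns its status, headers, and body. Lowercase header names, the 1-second fallback, and the attempt cap are assumptions.

```python
import time
from typing import Callable

# (status, headers, body). Assumption: header names are lowercase.
Response = tuple[int, dict[str, str], dict]


def send_with_retry(
    send: Callable[[], Response],
    max_attempts: int = 5,  # arbitrary cap
    sleep: Callable[[float], None] = time.sleep,
) -> Response:
    """Hypothetical helper: resend after each 429, waiting retry-after seconds."""
    response = send()
    for _ in range(max_attempts - 1):
        status, headers, _body = response
        if status != 429:
            break
        # Assumption: fall back to 1 second if the header is missing.
        sleep(float(headers.get("retry-after", "1")))
        response = send()
    return response
```

If the last attempt still gets a `429`, the helper returns it so the caller can decide what to do.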

Once the API checks a request against its budget, the response has these headers for that budget, whatever its status:

* `anthropic-ratelimit-requests-limit`
* `anthropic-ratelimit-requests-remaining`
* `anthropic-ratelimit-requests-reset`

A request refused before that check gets none of them, as in these cases:

* Its key, scope, or headers are wrong.
* Your organization doesn’t have the API, so [every request returns `404`](https://platform.claude.com/docs/en/manage-claude/claude-tag-api/troubleshooting#every-request-404).
* Your organization isn’t enabled for changes or has a restricted compliance configuration, so it gets an [access error](https://platform.claude.com/docs/en/manage-claude/claude-tag-api/troubleshooting#access-errors).
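
Code that reads these headers therefore has to allow for their absence. This sketch assumes lowercase header names and whole numbers for the limit and remaining count, and it leaves the reset value unparsed; `read_budget` is a hypothetical helper.

```python
from typing import Optional

PREFIX = "anthropic-ratelimit-requests-"


def read_budget(headers: dict[str, str]) -> Optional[dict]:
    """Hypothetical helper: the budget headers, or None if the response has none."""
    if PREFIX + "limit" not in headers:
        return None  # refused before the budget check
    return {
        # Assumption: limit and remaining are whole numbers.
        "limit": int(headers[PREFIX + "limit"]),
        "remaining": int(headers[PREFIX + "remaining"]),
        "reset": headers[PREFIX + "reset"],  # kept as the raw string
    }
```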

## Unrecognized values

These fields might gain values at any time:

* The `type` of a [guest policy](https://platform.claude.com/docs/en/manage-claude/claude-tag-api/setting-values#guest-policy) or a [reply mode](https://platform.claude.com/docs/en/manage-claude/claude-tag-api/setting-values#reply-mode)
* The `type` of a [setting’s source](https://platform.claude.com/docs/en/manage-claude/claude-tag-api/setting-values#source-types) or a Bundle target
* The `type` of a credential’s authentication or a domain entry’s action
* An error’s `error.details.error_code`

Write your code to accept an unrecognized value as a plain string instead of failing on it. For an unrecognized `error_code`, handle the response by its HTTP status.
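
One way to do that for errors is a lookup that falls back to the status. This is a sketch: `choose_action`, the action names, and the `some_future_code` value are hypothetical, and the mapping covers only a few cases.

```python
# Hypothetical action names for the codes and statuses this code knows.
ACTION_BY_CODE = {
    "credential_already_exists": "skip",
    "domain_already_exists": "skip",
}
ACTION_BY_STATUS = {400: "fix_request", 404: "not_found", 429: "wait_and_resend"}


def choose_action(status: int, body: dict) -> str:
    """Hypothetical helper: use error_code if it's known, else the HTTP status."""
    details = (body.get("error") or {}).get("details") or {}
    code = details.get("error_code")  # kept as a plain string, never rejected
    if code in ACTION_BY_CODE:
        return ACTION_BY_CODE[code]
    return ACTION_BY_STATUS.get(status, "report")


# An unrecognized error_code falls back to the status.
body = {"error": {"details": {"error_code": "some_future_code"}}}
print(choose_action(400, body))  # fix_request
```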