---
title: Claude Tag Bundle rules and limits
url: https://platform.claude.com/docs/en/manage-claude/claude-tag-api/bundle-rules-and-limits
description: Rules and limits for a Bundle's attachments, instructions, repositories, and plugins, and the Bundles and organizations for which the API refuses changes.
featureMetadata:
  status: beta
  betaHeader: experimental-claude-tag-2026-10-21
---

> **Beta:** The Claude Tag API is available to Claude Enterprise organizations only.

These rules apply when you read or change [Claude Tag Bundles](https://platform.claude.com/docs/en/manage-claude/claude-tag-api/bundles). For each error code and its fix, use [Claude Tag API troubleshooting](https://platform.claude.com/docs/en/manage-claude/claude-tag-api/troubleshooting#errors).

For credentials and domain entries, this page covers only [Bundles that the API can’t change](https://platform.claude.com/docs/en/manage-claude/claude-tag-api/bundle-rules-and-limits#claude-ai-only) and [organizations with restricted changes](https://platform.claude.com/docs/en/manage-claude/claude-tag-api/bundle-rules-and-limits#restricted-organizations). For the rest, see [Claude Tag credential fields and rules](https://platform.claude.com/docs/en/manage-claude/claude-tag-api/credential-rules) and [Claude Tag domain fields and rules](https://platform.claude.com/docs/en/manage-claude/claude-tag-api/domain-rules).

## Bundle object

The Bundle object holds a Bundle’s name, description, and instructions. It doesn’t hold the access that the Bundle grants.

(See `beta_claude_tag_bundle` on `beta/organization/claude_tag/bundles` in [the API reference](https://platform.claude.com/docs/en/api/beta/organization/claude_tag/bundles#beta_claude_tag_bundle).)

## Bundle attachments

A Bundle target records one Bundle attached to one Slack channel or Slack workspace.

(See `beta_claude_tag_bundle_target` on `beta/organization/claude_tag/bundles/targets` in [the API reference](https://platform.claude.com/docs/en/api/beta/organization/claude_tag/bundles/targets#beta_claude_tag_bundle_target).)

These rules apply when you [attach a Bundle](https://platform.claude.com/docs/en/manage-claude/claude-tag-api/bundles#attach) or [detach a Bundle](https://platform.claude.com/docs/en/manage-claude/claude-tag-api/bundles#detach):

* **Target ID:** It’s opaque, and it’s never the channel’s or workspace’s own ID. The same Bundle and channel or workspace always have the same target ID, even after you detach and attach again.
* **Bundle ID:** A Bundle target doesn’t hold its Bundle’s ID, but requests for the target need both the Bundle ID and the target ID.
* **Attaching again:** A Bundle is attached to a channel or workspace at most once. A repeat returns `200` with the existing Bundle target.
* **Detaching again:** A repeat returns `404`.
* **Settings:** Neither request changes the channel’s or workspace’s settings.
* **On-call setup:** Both requests return `400` for the [on-call Bundle](https://platform.claude.com/docs/en/manage-claude/claude-tag-api/bundle-rules-and-limits#on-call-bundle) and for a channel or workspace that an [on-call setup](https://claude.com/docs/claude-tag/admins/setup-oncall) manages.

This request reads one Bundle target by its ID and its Bundle’s ID:

<CodeGroup>
  ```bash cURL
  curl "https://api.anthropic.com/v1/organizations/claude_tag/bundles/capp_011CZkZjLP1cWxj5EtMmdgbq/targets/btgt_011CZkZpBv9yQd6wKhAr8MnU1CZkZwPd5fSj8tMxUr3ZcH" \
    -H "x-api-key: $ANTHROPIC_API_KEY" \
    -H "anthropic-version: 2026-10-21" \
    -H "anthropic-beta: experimental-claude-tag-2026-10-21"
  ```

  ```bash CLI
  ant beta:organization:claude-tag:bundles:targets retrieve \
    --bundle-id capp_011CZkZjLP1cWxj5EtMmdgbq \
    --target-id btgt_011CZkZpBv9yQd6wKhAr8MnU1CZkZwPd5fSj8tMxUr3ZcH
  ```

  ```python Python
  import anthropic

  client = anthropic.Anthropic()

  target = client.beta.organization.claude_tag.bundles.targets.retrieve(
      "btgt_011CZkZpBv9yQd6wKhAr8MnU1CZkZwPd5fSj8tMxUr3ZcH",
      bundle_id="capp_011CZkZjLP1cWxj5EtMmdgbq",
  )

  print(target.type)
  ```

  ```typescript TypeScript
  import Anthropic from "@anthropic-ai/sdk";

  const client = new Anthropic();

  const target = await client.beta.organization.claudeTag.bundles.targets.retrieve(
    "btgt_011CZkZpBv9yQd6wKhAr8MnU1CZkZwPd5fSj8tMxUr3ZcH",
    { bundle_id: "capp_011CZkZjLP1cWxj5EtMmdgbq" }
  );

  console.log(target.type);
  ```

  ```csharp C#
  using System;
  using Anthropic;

  AnthropicClient client = new();

  var target = await client.Beta.Organization.ClaudeTag.Bundles.Targets.Retrieve(
      "btgt_011CZkZpBv9yQd6wKhAr8MnU1CZkZwPd5fSj8tMxUr3ZcH",
      new() { BundleID = "capp_011CZkZjLP1cWxj5EtMmdgbq" }
  );

  Console.WriteLine(target.Type.Raw());
  ```

  ```go Go
  package main

  import (
  	"context"
  	"fmt"
  	"log"

  	"github.com/anthropics/anthropic-sdk-go/v2"
  )

  func main() {
  	client := anthropic.NewClient()

  	target, err := client.Beta.Organization.ClaudeTag.Bundles.Targets.Get(
  		context.Background(),
  		"btgt_011CZkZpBv9yQd6wKhAr8MnU1CZkZwPd5fSj8tMxUr3ZcH",
  		anthropic.BetaOrganizationClaudeTagBundleTargetGetParams{
  			BundleID: "capp_011CZkZjLP1cWxj5EtMmdgbq",
  		},
  	)
  	if err != nil {
  		log.Fatal(err)
  	}

  	fmt.Println(target.Type)
  }
  ```

  ```java Java
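  import com.anthropic.client.AnthropicClient;
  import com.anthropic.client.okhttp.AnthropicOkHttpClient;
  import com.anthropic.models.beta.organization.claudetag.bundles.targets.TargetRetrieveParams;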

  void main() {
      AnthropicClient client = AnthropicOkHttpClient.fromEnv();

      var params = TargetRetrieveParams.builder()
          .bundleId("capp_011CZkZjLP1cWxj5EtMmdgbq")
          .build();
      var target = client.beta().organization().claudeTag().bundles().targets()
          .retrieve("btgt_011CZkZpBv9yQd6wKhAr8MnU1CZkZwPd5fSj8tMxUr3ZcH", params);

      IO.println(target.type().asString());
  }
  ```

  ```php PHP
  <?php

  require_once __DIR__ . '/vendor/autoload.php';

  use Anthropic\Client;

  $client = new Client();

  $target = $client->beta->organization->claudeTag->bundles->targets->retrieve(
      targetID: 'btgt_011CZkZpBv9yQd6wKhAr8MnU1CZkZwPd5fSj8tMxUr3ZcH',
      bundleID: 'capp_011CZkZjLP1cWxj5EtMmdgbq',
  );

  echo "{$target->type}\n";
  ```

  ```ruby Ruby
  require "anthropic"

  client = Anthropic::Client.new

  bundle_id = "capp_011CZkZjLP1cWxj5EtMmdgbq"
  target_id = "btgt_011CZkZpBv9yQd6wKhAr8MnU1CZkZwPd5fSj8tMxUr3ZcH"
  target = client.beta.organization.claude_tag.bundles.targets.retrieve(
    target_id,
    bundle_id: bundle_id
  )

  puts target.type
  ```

  ```rust Rust
  // cargo add anthropic --features admin
  let client = Client::from_env()?;

  let params = TargetRetrieveParams::builder()
      .bundle_id("capp_011CZkZjLP1cWxj5EtMmdgbq")
      .target_id("btgt_011CZkZpBv9yQd6wKhAr8MnU1CZkZwPd5fSj8tMxUr3ZcH")
      .build();
  let target = client
      .beta()
      .organization()
      .claude_tag()
      .bundles()
      .targets()
      .retrieve(params)
      .await?;

  println!("{}", target.kind());
  ```
</CodeGroup>
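Because a Bundle target doesn’t hold its Bundle’s ID, one option is to store both IDs together. This minimal sketch does that and treats a repeated detach as already done. `TargetRef` and `detach_done` are hypothetical names, and the URL follows the cURL request above.

```python
from dataclasses import dataclass

BASE_URL = "https://api.anthropic.com/v1/organizations/claude_tag/bundles"


@dataclass(frozen=True)
class TargetRef:
    """Hypothetical record that keeps the two IDs a target request needs."""

    bundle_id: str
    target_id: str

    def url(self) -> str:
        return f"{BASE_URL}/{self.bundle_id}/targets/{self.target_id}"


def detach_done(status: int) -> bool:
    """Hypothetical helper: True if no further detach request is needed."""
    # Assumption: both IDs are known to be valid, so 404 means a repeated detach.
    return 200 <= status < 300 or status == 404


ref = TargetRef(
    bundle_id="capp_011CZkZjLP1cWxj5EtMmdgbq",
    target_id="btgt_011CZkZpBv9yQd6wKhAr8MnU1CZkZwPd5fSj8tMxUr3ZcH",
)
print(ref.url())
print(detach_done(404))  # True
print(detach_done(400))  # False
```

A `404` has other causes, such as a Bundle that Claude Tag manages, so treat it as success only for IDs that you already used.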

## Bundle instructions

To change a Bundle’s instructions, send `instructions` (C#, Go: `Instructions`) to [Update Bundle](https://platform.claude.com/docs/en/api/beta/organization/claude_tag/bundles/update):

| Value in the JSON body | Result |
| ----- | ----- |
| Text | Replaces the instructions with the text as sent, without trimming it |
| An empty string or `null` | Clears the instructions |
| Left out | Changes nothing |

To clear the instructions, send an empty string, because some clients leave a `null` field out of the request.

An update returns `400` if the text:

* Is longer than 10,000 bytes (not characters) of UTF-8
* Isn’t empty but has no visible character, such as text with only white space
* Holds hidden characters, such as control characters, directional formatting characters, or runs of invisible characters

Tabs, line feeds, and carriage returns don’t count as hidden.

The API skips the checks for visible and hidden characters when the text is identical to the stored instructions.
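You can catch most of these errors before you send the request. This minimal sketch approximates the checks above. The function names are hypothetical, the character sets for “visible” and “hidden” are assumptions, and the sketch doesn’t check for runs of invisible characters.

```python
import unicodedata
from typing import Optional

MAX_BYTES = 10_000
ALLOWED_CONTROLS = {"\t", "\n", "\r"}
# Assumption: these Unicode bidirectional controls stand in for the API's
# "directional formatting characters".
DIRECTIONAL = set(
    "\u061c\u200e\u200f\u202a\u202b\u202c\u202d\u202e\u2066\u2067\u2068\u2069"
)


def is_visible(ch: str) -> bool:
    # Assumption: white space, control (Cc), and format (Cf) characters are invisible.
    return not ch.isspace() and unicodedata.category(ch) not in ("Cc", "Cf")


def is_hidden(ch: str) -> bool:
    is_control = unicodedata.category(ch) == "Cc" and ch not in ALLOWED_CONTROLS
    return is_control or ch in DIRECTIONAL


def instruction_problems(text: str, stored: Optional[str] = None) -> list[str]:
    """Hypothetical pre-check that lists likely causes of a 400 response."""
    problems = []
    # The limit counts UTF-8 bytes, not characters.
    if len(text.encode("utf-8")) > MAX_BYTES:
        problems.append("too long")
    # Text identical to the stored instructions skips the character checks.
    if text == stored:
        return problems
    if text and not any(is_visible(ch) for ch in text):
        problems.append("no visible character")
    if any(is_hidden(ch) for ch in text):
        problems.append("hidden character")
    return problems


# 5,001 two-byte characters take 10,002 bytes.
print(instruction_problems("\u00e9" * 5_001))  # ['too long']
print(instruction_problems(" \n"))  # ['no visible character']
print(instruction_problems(""))  # []
```

An empty result doesn’t guarantee that the API accepts the text, so still handle a `400` response.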

[Running sessions](https://claude.com/docs/claude-tag/concepts/glossary#session) keep the instructions that they started with.

A Bundle’s instructions never appear in a channel’s or workspace’s settings, even when you [read what applies in a channel](https://platform.claude.com/docs/en/manage-claude/claude-tag-api/audit#read-what-applies).

A channel’s or workspace’s instructions have different [accepted values](https://platform.claude.com/docs/en/manage-claude/claude-tag-api/setting-values#accepted-values). For example, text with no visible character clears them.

## Repository entries

A Bundle’s write access list is in `repositories` (C#, Go: `Repositories`), and its read-only list is in `read_only_repositories` (Java, PHP: `readOnlyRepositories`; C#, Go: `ReadOnlyRepositories`).

### Connected GitHub organizations

What counts as a connected GitHub organization depends on its host:

* **github.com:** The GitHub organization has Claude’s GitHub App installed and is connected in claude.ai.
* **A GitHub Enterprise host that’s set up in claude.ai:** The GitHub organization has that host’s GitHub App installed.

A personal account or a suspended installation doesn’t count. On either host, the GitHub App reaches the repositories that its installation covers.

### Repository entry forms

| Form | What it names | Lists that take it |
| ----- | ----- | ----- |
| `owner/repo` | One repository on github.com | Both |
| `owner/*` | Every repository that the GitHub App reaches in `owner` | Write access |
| `host/owner/repo`, `host/owner/*` | The same as `owner/repo` or `owner/*`, on a GitHub Enterprise host | Write access |

In these forms, `owner` is a GitHub organization, and `host` is never `github.com`. An `owner/*` entry also covers repositories that the GitHub App reaches in that GitHub organization later.
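This minimal sketch applies the table to find which lists can take an entry. `allowed_lists` is a hypothetical helper, `github.example.com` is a placeholder host, and the sketch checks only the shape of the entry, not whether the GitHub App reaches it.

```python
def allowed_lists(entry: str) -> list[str]:
    """Hypothetical helper: name the lists that accept this entry form."""
    parts = entry.split("/")
    if len(parts) not in (2, 3) or not all(parts):
        raise ValueError(f"not a repository entry: {entry}")
    if len(parts) == 3 and parts[0].lower() == "github.com":
        raise ValueError("leave out the host for github.com")
    # Only owner/repo on github.com can go in the read-only list.
    if len(parts) == 2 and parts[1] != "*":
        return ["repositories", "read_only_repositories"]
    return ["repositories"]


print(allowed_lists("acme/api"))  # ['repositories', 'read_only_repositories']
print(allowed_lists("acme/*"))  # ['repositories']
# Placeholder GitHub Enterprise host.
print(allowed_lists("github.example.com/acme/api"))  # ['repositories']
```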

### Repository reads

[Get Bundle Repositories](https://platform.claude.com/docs/en/api/beta/organization/claude_tag/bundles/repositories/retrieve) returns both lists with no pagination. The lists follow these rules:

* A repository with write access appears only in the write access list.
* Entries use the names that GitHub has at the time of the request, so an entry changes when a repository or GitHub organization is renamed.
* Each list is sorted by Unicode code point, ignoring case.
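To compare your own copy with a read, you can sort it in the same order. This minimal sketch assumes that “ignoring case” means lowercasing each entry before comparing code points. `in_read_order` and the entries are hypothetical.

```python
def in_read_order(entries: list[str]) -> list[str]:
    """Hypothetical helper: sort entries the way a read might return them."""
    # Python compares strings by code point. Assumption: case is ignored by lowercasing.
    return sorted(entries, key=str.lower)


saved = ["Beta/*", "acme/Web", "acme/api_v2", "acme/api-v1"]
print(in_read_order(saved))  # ['acme/api-v1', 'acme/api_v2', 'acme/Web', 'Beta/*']
```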

### Repository updates

[Update Bundle Repositories](https://platform.claude.com/docs/en/api/beta/organization/claude_tag/bundles/repositories/update) takes one list or both. It removes every entry that you leave out of a list you send, including entries added in claude.ai. If you keep your own copy of a list, read the current one first and merge in the entries to keep.

| Value in the JSON body | Result |
| ----- | ----- |
| A list of entries | Replaces the list, ignoring order, letter case, and repeats |
| An empty list or `null` | Clears the list |
| Left out | Changes nothing in that list |

To clear a list, send your client’s empty list:

* **Write access list:** `[]` (Go: `[]string{}`; Java: `List.of()`; CLI: `--repository '[]'`)
* **Read-only list:** `[]` (Go: `[]string{}`; Java: `List.of()`; CLI: `--read-only-repository '[]'`)
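This minimal sketch merges your changes into a list that you just read, then builds a JSON body that keeps “left out” separate from “empty”. The function names and entries are hypothetical, and it assumes that the request body uses the `repositories` and `read_only_repositories` field names.

```python
import json
from typing import Optional


def merge(current: list[str], add: list[str], remove: list[str]) -> list[str]:
    """Hypothetical helper: keep current entries, add new ones, drop removed ones."""
    drop = {entry.lower() for entry in remove}
    merged: dict[str, str] = {}
    for entry in [*current, *add]:
        key = entry.lower()  # The API ignores letter case and repeats.
        if key not in drop:
            merged.setdefault(key, entry)
    return list(merged.values())


def update_body(
    write: Optional[list[str]] = None, read_only: Optional[list[str]] = None
) -> str:
    """Hypothetical helper: None leaves a list out, and [] clears it."""
    body = {}
    # Assumption: the update uses the same field names as the Bundle's lists.
    if write is not None:
        body["repositories"] = write
    if read_only is not None:
        body["read_only_repositories"] = read_only
    return json.dumps(body)


current = ["acme/api", "acme/web"]  # Stands in for a fresh read.
write = merge(current, add=["Acme/API", "acme/docs"], remove=["acme/web"])
print(update_body(write=write))  # {"repositories": ["acme/api", "acme/docs"]}
print(update_body(read_only=[]))  # {"read_only_repositories": []}
```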

Clearing a list doesn’t end [access that a removal leaves](https://platform.claude.com/docs/en/manage-claude/claude-tag-api/bundle-rules-and-limits#access-that-a-removal-leaves). An update also reaches running sessions, but not immediately.

An added entry is one that a current read doesn’t return in the same list. Narrowing `acme/*` to `acme/api` adds an entry. So does sending a name that only an earlier read returned.

If the API refuses any entry, it stores nothing. Entries must follow these rules:

* Each added entry must be in a connected GitHub organization. If it names one repository, the GitHub App must reach that repository.
* The write access list can’t hold both `owner/*` and a repository of the same owner.
* The read-only list can’t name a repository that the write access list covers in the same request.
* If you send only one list, an added entry can’t cover a repository that the Bundle holds in the other list. To move a repository, send both lists.
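The last three rules depend only on the lists, so you can check them locally. This minimal sketch uses hypothetical function names. It assumes that a write access `owner/*` entry counts as holding each of that owner’s repositories, and it can’t check the first rule.

```python
from typing import Optional


def covers(entry: str, repo: str) -> bool:
    """True if entry names repo directly or through an owner/* wildcard."""
    entry, repo = entry.lower(), repo.lower()
    if entry.endswith("/*"):
        return repo.rsplit("/", 1)[0] == entry[:-2]
    return entry == repo


def added(sent: list[str], current: list[str]) -> list[str]:
    """Entries that a current read doesn't return in the same list."""
    known = {entry.lower() for entry in current}
    return [entry for entry in sent if entry.lower() not in known]


def conflicts(
    current_write: list[str],
    current_read: list[str],
    write: Optional[list[str]] = None,
    read: Optional[list[str]] = None,
) -> list[str]:
    """Hypothetical pre-check. None means the list is left out of the request."""
    problems = []
    if write is not None:
        wildcards = [e for e in write if e.endswith("/*")]
        named = [e for e in write if not e.endswith("/*")]
        problems += [f"{w} covers {n}" for w in wildcards for n in named if covers(w, n)]
    if write is not None and read is not None:
        problems += [f"{r} has write access" for r in read if any(covers(w, r) for w in write)]
    elif write is not None:
        for entry in added(write, current_write):
            problems += [f"{r} is read-only" for r in current_read if covers(entry, r)]
    elif read is not None:
        # Assumption: a stored owner/* entry holds each repository of that owner.
        for entry in added(read, current_read):
            if any(covers(w, entry) for w in current_write):
                problems.append(f"{entry} has write access")
    return problems


# Narrowing a wildcard adds an entry.
print(added(["acme/api"], ["acme/*"]))  # ['acme/api']

# Moving acme/web to write access needs both lists.
new_write = ["acme/api", "acme/web"]
print(conflicts(["acme/api"], ["acme/web"], write=new_write))  # ['acme/web is read-only']
print(conflicts(["acme/api"], ["acme/web"], write=new_write, read=[]))  # []
```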

### Access that a removal leaves

After you remove a repository from a list, Claude can keep access in these ways:

* **Both kinds of access:** A person can give a repository both write and read-only access in claude.ai. If you remove it from the write access list alone, it appears in the read-only list. To remove both kinds, send both lists without it.
* **Other Bundles:** A session can write to a repository if any of its Bundles grants write access, even when another grants only read-only access. That includes [Bundles that Claude Tag manages](https://platform.claude.com/docs/en/manage-claude/claude-tag-api/bundle-rules-and-limits#claude-tag-managed), such as a channel’s own Bundle.
* **Running sessions:** A session keeps what it already copied from the repository.
* **Unlisted access:** The Bundle keeps any [access the lists leave out](https://platform.claude.com/docs/en/manage-claude/claude-tag-api/bundle-rules-and-limits#unlisted-access).
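This minimal sketch shows how write access from any one Bundle outranks read-only access from another. The function names and Bundle data are hypothetical, and the result reflects only the lists that you pass in.

```python
def covers(entry: str, repo: str) -> bool:
    """True if entry names repo directly or through an owner/* wildcard."""
    entry, repo = entry.lower(), repo.lower()
    if entry.endswith("/*"):
        return repo.rsplit("/", 1)[0] == entry[:-2]
    return entry == repo


def listed_access(bundles: list[dict[str, list[str]]], repo: str) -> str:
    """Hypothetical helper: the strongest access the listed Bundles grant."""
    if any(covers(e, repo) for b in bundles for e in b["repositories"]):
        return "write"
    if any(covers(e, repo) for b in bundles for e in b["read_only_repositories"]):
        return "read-only"
    return "none listed"


# Placeholder data for two Bundles that apply to the same session.
bundles = [
    {"repositories": [], "read_only_repositories": ["acme/api"]},
    {"repositories": ["acme/*"], "read_only_repositories": []},
]
print(listed_access(bundles, "acme/api"))  # write
print(listed_access(bundles[:1], "acme/api"))  # read-only
```

A result of `none listed` doesn’t prove that Claude has no access, because unlisted access and Bundles that Claude Tag manages aren’t in the input.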

### Access the lists leave out

A read of a Bundle’s repositories leaves out these kinds of access:

| Access | Why it matters |
| ----- | ----- |
| To a personal account’s repositories | Can be write access |
| Through a GitHub Enterprise host that uses a port other than 443 or is set up twice | Can be write access |
| To a GitHub organization that was disconnected | Can work and be listed again if the connection comes back |
| To a repository that the GitHub App stopped reaching | Can work and be listed again if the repository comes back |

This access stays in the Bundle even when you clear both lists, so change it in claude.ai. The one exception is that adding `owner/*` drops access to the repositories that the GitHub App stopped reaching in that GitHub organization.

## Renamed repositories

Your own saved copy of a list can hold a name that has changed on GitHub. The API refuses such a former name, with exceptions if something else has taken the name. [When a former name is accepted](https://platform.claude.com/docs/en/manage-claude/claude-tag-api/bundle-rules-and-limits#old-name-not-refused), it can grant access to a different repository.

The error depends on what changed:

* **A repository was renamed:** The request returns `400` with `repository_renamed`.
* **A repository was transferred to another connected GitHub organization:** The request can also return `repository_renamed`.
* **A GitHub organization was renamed:** A request with its former `owner/*` entry returns `repository_not_available`.

With `repository_renamed`, the `error.details.current_names` field maps each former name to the current one. Update your list and send it again.
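This minimal sketch applies that map to a saved list. `apply_renames` is a hypothetical helper, and the error body is a trimmed stand-in that holds only the `error.details.current_names` field.

```python
def apply_renames(entries: list[str], error_body: dict) -> list[str]:
    """Hypothetical helper: replace former names with current ones."""
    current_names = error_body["error"]["details"]["current_names"]
    # Assumption: names can be matched without regard to letter case.
    renames = {old.lower(): new for old, new in current_names.items()}
    updated = [renames.get(entry.lower(), entry) for entry in entries]
    # Drop exact repeats while keeping the original order.
    return list(dict.fromkeys(updated))


# Trimmed stand-in for a repository_renamed response body.
error_body = {"error": {"details": {"current_names": {"acme/api": "acme/api-v1"}}}}
print(apply_renames(["acme/api", "acme/web"], error_body))  # ['acme/api-v1', 'acme/web']
```

Save the updated list as your own copy too, so that the former name isn’t sent again later.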

### Stored names

The Bundle stores each repository’s name as of the last change to the list that holds it. That stored name affects [when a former name is accepted](https://platform.claude.com/docs/en/manage-claude/claude-tag-api/bundle-rules-and-limits#old-name-not-refused). These requests don’t update stored names:

* A request that changes nothing
* A request that only removes entries, if your organization stores data outside the US
* A request that only removes entries, if your organization uses, might use, or couldn’t be checked for a [customer-managed encryption key](https://platform.claude.com/docs/en/manage-claude/cmek) (CMEK)

### When another repository takes the name

Suppose the Bundle holds `acme/api`. That repository is renamed `acme/api-v1`, and another repository takes the name `acme/api`. The result depends on the write access list that you send:

| List you send | Result |
| ----- | ----- |
| `["acme/api"]` | Returns `repository_renamed`, with `acme/api` mapped to `acme/api-v1` |
| `["acme/api-v1"]` | Changes nothing |
| `["acme/api", "acme/api-v1"]` | Grants both repositories |

To grant only the repository that took the name, send both entries in one request. Then, send `["acme/api"]` in the next.
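This minimal sketch builds the write access list for each of the two requests while keeping the Bundle’s other entries. `swap_steps` is a hypothetical helper, and `acme/web` is a placeholder for an unrelated entry.

```python
def swap_steps(
    current: list[str], taken_name: str, renamed: str
) -> tuple[list[str], list[str]]:
    """Hypothetical helper: lists to send, in order, to grant only taken_name."""
    # Request 1 names both repositories, so the former name is accepted.
    both = list(dict.fromkeys([*current, renamed, taken_name]))
    # Request 2 drops the renamed repository.
    final = [entry for entry in both if entry != renamed]
    return both, final


current = ["acme/api-v1", "acme/web"]  # A read returns the current names.
first, second = swap_steps(current, taken_name="acme/api", renamed="acme/api-v1")
print(first)  # ['acme/api-v1', 'acme/web', 'acme/api']
print(second)  # ['acme/web', 'acme/api']
```

Between the two requests, the Bundle grants both repositories.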

### When a former name is accepted

Suppose that another repository or GitHub organization took a former name, and that you’re allowed to add it. The API accepts the name in these cases:

* You also send the renamed repository’s current name.
* The list that holds the repository changed after the rename, so the Bundle stores the new name.
* The repository was renamed twice with no update to its [stored name](https://platform.claude.com/docs/en/manage-claude/claude-tag-api/bundle-rules-and-limits#stored-names) in between, and you send the middle name.
* The repository was deleted or transferred.
* The entry is `owner/*`, and another connected GitHub organization took the name.

The request then has two effects:

* It grants access to whatever took the name.
* It removes a renamed repository or GitHub organization that you left out.

## Plugin entries

A Bundle’s plugins are in `plugin_ids` (Java: `pluginIds`; C#: `PluginIds`; PHP: `pluginIDs`; Go: `PluginIDs`).

The [Plugins API](https://platform.claude.com/docs/en/manage-claude/plugins-api) returns your organization’s plugin IDs as a paginated list. That API isn’t available to organizations with HIPAA readiness enabled.

### Plugin reads

[Get Bundle Plugins](https://platform.claude.com/docs/en/api/beta/organization/claude_tag/bundles/plugins/retrieve) returns everything that the Bundle holds, with no pagination. It doesn’t show whether a plugin loads. The list can hold these entries, which you can send back unchanged:

* Plugins that were hidden from members after they were added
* Plugins that stopped loading because they were deleted, withheld by content scanning, or hidden with their marketplace
* Entries stored through claude.ai that aren’t plugin IDs

### Plugin updates

[Update Bundle Plugins](https://platform.claude.com/docs/en/api/beta/organization/claude_tag/bundles/plugins/update) removes every plugin that you leave out, and you can’t always add [removed plugins](https://platform.claude.com/docs/en/manage-claude/claude-tag-api/bundle-rules-and-limits#removed-plugins) back.

If you keep your own copy of the list, read the current one first and merge in the plugins added since your last request. The list can change between your requests in cases such as these:

* A person edits it in claude.ai, which [read-only mode](https://platform.claude.com/docs/en/manage-claude/claude-tag-api/read-only-mode) doesn’t prevent.
* A person connects a credential. For some services, claude.ai then adds Anthropic’s plugin for the service.
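One way to keep those additions is to compare a fresh read with the list that you last sent. This minimal sketch uses a hypothetical `merge_plugins` helper and placeholder IDs that don’t follow the real ID format.

```python
def merge_plugins(
    wanted: list[str], last_sent: list[str], current: list[str]
) -> list[str]:
    """Hypothetical helper: your list plus plugins added since your last request."""
    previous = set(last_sent)
    added_elsewhere = [plugin for plugin in current if plugin not in previous]
    # dict.fromkeys drops repeats and keeps the first occurrence.
    return list(dict.fromkeys([*wanted, *added_elsewhere]))


# Placeholder IDs. Someone added plugin-c in claude.ai, and you want to drop plugin-b.
plugin_ids = merge_plugins(
    wanted=["plugin-a"],
    last_sent=["plugin-a", "plugin-b"],
    current=["plugin-a", "plugin-b", "plugin-c"],
)
print(plugin_ids)  # ['plugin-a', 'plugin-c']
```

If someone removed a plugin in claude.ai and it’s still in `wanted`, this sketch sends it again, and it counts as an added plugin.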

The request body accepts only `plugin_ids` (Java: `pluginIds`; C#: `PluginIds`; PHP: `pluginIDs`; Go: `PluginIDs`), and any other field returns `400`.

| Value in the JSON body | Result |
| ----- | ----- |
| A list of IDs | Replaces the list, ignoring repeats |
| An empty list or `null` | Clears the list |
| Left out | Changes nothing |

To clear the list, send `[]` (Go: `[]string{}`; Java: `List.of()`; CLI: `--plugin-id '[]'`).

An update can’t reorder plugins. Those that you keep stay in their existing order, and added plugins follow them in the order that you sent.
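This minimal sketch predicts the order that results from an update under that rule. `resulting_order` and the plugin IDs are hypothetical.

```python
def resulting_order(current: list[str], sent: list[str]) -> list[str]:
    """Hypothetical model of the stored order after an update."""
    unique_sent = list(dict.fromkeys(sent))  # Repeats are ignored.
    kept = [plugin for plugin in current if plugin in unique_sent]
    new = [plugin for plugin in unique_sent if plugin not in current]
    return kept + new


# Placeholder IDs. Sending c before a doesn't move c ahead of a.
print(resulting_order(["a", "b", "c"], ["d", "c", "a"]))  # ['a', 'c', 'd']
```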

Sessions that start after an update use the new list. A session that keeps running doesn’t gain an added plugin, and it might keep a removed one.

### Conditions for adding plugins

An added plugin is one that the Bundle doesn’t already hold. The API checks only added plugins, and it stores nothing if it refuses any of them. [Organizations with restricted changes](https://platform.claude.com/docs/en/manage-claude/claude-tag-api/bundle-rules-and-limits#restricted-organizations) might be unable to add any plugin.

A request returns `400` with `plugin_not_available` unless each added plugin meets all of these conditions:

* **Owner:** Your organization owns the plugin, or Anthropic publishes it. You can’t add a member’s own plugin.
* **Marketplace:** If the plugin comes from a marketplace that Anthropic publishes, your organization hasn’t hidden that marketplace.
* **Approval:** For some plugins from Anthropic’s marketplaces, the marketplace has been added or the plugin has been approved in claude.ai.
* **Scanning:** [Content scanning](https://platform.claude.com/docs/en/manage-claude/plugins-api#content-scanning) doesn’t withhold the plugin.
* **Groups:** No group of members has its own [installation setting](https://platform.claude.com/docs/en/manage-claude/plugins-api#installation-settings) for the plugin.
* **Plugin setting:** No administrator has set the plugin to `not_available`.
* **Marketplace default:** If the plugin has no organization-wide setting, no administrator has set its marketplace’s default to `not_available`.
* **Skills:** Your organization hasn’t turned skills off in claude.ai. Plugins that Anthropic publishes for Claude Tag are exempt.

A plugin’s setting can also show `not_available` because nobody chose one. That doesn’t prevent you from adding the plugin.
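This minimal sketch shows how the group, plugin setting, and marketplace default conditions combine. `blocked_by_settings` and its parameters are hypothetical, `None` stands for a setting that no administrator chose, and `"other"` is a placeholder for any value other than `not_available`. The remaining conditions aren’t modeled.

```python
from typing import Optional


def blocked_by_settings(
    has_group_setting: bool,
    plugin_setting: Optional[str],
    marketplace_default: Optional[str],
) -> bool:
    """Hypothetical check. None means that no administrator chose a value."""
    if has_group_setting:
        return True
    if plugin_setting is not None:
        # An organization-wide setting takes the marketplace default out of play.
        return plugin_setting == "not_available"
    return marketplace_default == "not_available"


print(blocked_by_settings(False, None, None))  # False
print(blocked_by_settings(False, None, "not_available"))  # True
# "other" is a placeholder, not a real setting value.
print(blocked_by_settings(False, "other", "not_available"))  # False
```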

### Removed plugins

The API can restore a removed plugin only if your organization has no [restriction on changes](https://platform.claude.com/docs/en/manage-claude/claude-tag-api/bundle-rules-and-limits#restricted-organizations). The plugin must also still meet the [conditions for adding plugins](https://platform.claude.com/docs/en/manage-claude/claude-tag-api/bundle-rules-and-limits#plugins-you-can-add).

To meet them, you might need to clear the plugin’s `not_available` settings or group settings, which can make it available to more members. Note those settings before you clear them, and restore them after the plugin is back in every Bundle.
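This minimal sketch shows the save, clear, and restore pattern with a context manager. A plain dictionary with hypothetical keys stands in for the plugin’s settings, so replace its reads and writes with your own calls.

```python
from collections.abc import Iterator
from contextlib import contextmanager


@contextmanager
def cleared(settings: dict[str, str], keys: list[str]) -> Iterator[None]:
    """Hypothetical helper: clear keys, then restore them on exit."""
    saved = {key: settings[key] for key in keys if key in settings}
    for key in saved:
        del settings[key]
    try:
        yield
    finally:
        # Runs even if adding the plugin fails, so the wider access doesn't linger.
        settings.update(saved)


# Placeholder store and keys, not API fields.
settings = {"organization": "not_available", "group:contractors": "not_available"}
with cleared(settings, ["organization", "group:contractors"]):
    print(settings)  # {}
    # Add the plugin back to every Bundle here.
print(len(settings))  # 2
```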

## Bundle limits

These limits cover repositories and plugins. The rules for [Bundle instructions](https://platform.claude.com/docs/en/manage-claude/claude-tag-api/bundle-rules-and-limits#instructions) include a size limit.

### Repository limits

These limits apply only to [repository updates](https://platform.claude.com/docs/en/manage-claude/claude-tag-api/bundle-rules-and-limits#what-you-can-send) that add an entry. A request over any of them returns `400` with `repository_limit_exceeded`.

| Limit | Value |
| ----- | ----- |
| Distinct entries in a list that you add to | 1,000 |
| GitHub organizations and personal accounts in which the Bundle holds access | 32 |
| Individually named repositories with write access in one GitHub organization or personal account | 5,000 |
| Read-only repositories in one GitHub organization or personal account | 5,000 |

An `owner/*` entry counts once toward the limit of 1,000. The other limits also count [access the lists leave out](https://platform.claude.com/docs/en/manage-claude/claude-tag-api/bundle-rules-and-limits#unlisted-access).

A Bundle filled in claude.ai can hold more than 1,000 entries in a list. You can read such a list, send it back, and remove entries from it. To add an entry, bring the list, including the new entry, down to 1,000 entries or fewer in the same request.

### Plugin limits

| Limit | Value | At the limit |
| ----- | ----- | ----- |
| Distinct IDs in a request that adds a plugin | 200 | A request with more returns `400` with `plugin_limit_exceeded`. |
| Plugins that a session loads across all of its Bundles | 200 | The session loads no more. |

You can still send back a list of more than 200 IDs, unchanged or shortened.
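The limits of 1,000 repository entries and 200 plugin IDs share one shape: they apply only when the request adds something. This minimal sketch checks both with a hypothetical `over_limit` helper and placeholder entries. It assumes that repository entries are counted without regard to letter case.

```python
from collections.abc import Callable


def over_limit(
    sent: list[str],
    current: list[str],
    limit: int,
    key: Callable[[str], str] = str,
) -> bool:
    """Hypothetical check: True if the request adds an entry and exceeds limit."""
    distinct = {key(entry) for entry in sent}
    adds = bool(distinct - {key(entry) for entry in current})
    return adds and len(distinct) > limit


# Placeholder list of 1,200 repositories. Assumption: lowercase before counting.
repos = [f"acme/repo-{n}" for n in range(1_200)]
print(over_limit(repos, repos, 1_000, str.lower))  # False
print(over_limit(repos + ["acme/new"], repos, 1_000, str.lower))  # True
print(over_limit(repos[:999] + ["acme/new"], repos, 1_000, str.lower))  # False

plugins = [f"plugin-{n}" for n in range(200)]  # Placeholder IDs.
print(over_limit(plugins + ["plugin-new"], plugins, 200))  # True
```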

## Bundles that the API can’t change

A Bundle’s contents are its instructions, repositories, plugins, credentials, and domain entries. You can change some Bundles’ contents only in claude.ai, so ask someone [who can change a Bundle in claude.ai](https://platform.claude.com/docs/en/manage-claude/claude-tag-api/bundle-rules-and-limits#who-can-change).

### The on-call Bundle

The on-call Bundle is the one that claude.ai attaches as part of an [on-call setup](https://claude.com/docs/claude-tag/admins/setup-oncall). You can list and read it. Changing its contents returns `400` with `bundle_on_call`.

### Bundles with an unsupported attachment

The API can change a Bundle attached to channels, group direct messages, workspaces, or your Slack defaults (Claude Tag’s **Slack** page in claude.ai). A [channel rule](https://claude.com/docs/claude-tag/admins/attach-to-scope#attach-a-bundle-to-channels-by-name), which applies the Bundle to channels by name, doesn’t prevent changes either.

Most other attachments are unsupported, such as one to a project or to an Enterprise Grid as a whole. You can delete such a Bundle’s credentials, but any other change to its contents returns `400` with `bundle_attachment_not_supported`.

Most unsupported attachments have no Bundle target, so a list of the Bundle’s targets might not show them.

### Bundles that Claude Tag manages

The API doesn’t list Bundles that Claude Tag manages for itself, and requests for them return `404`. One example is a channel’s own Bundle, which Claude Tag creates for a channel and people change in claude.ai.

### Who can change a Bundle in claude.ai

Organization owners and [Claude Tag admins](https://claude.com/docs/claude-tag/concepts/glossary#claude-tag-admin) create, edit, and delete Bundles. Only an organization owner can delete a Bundle that a channel rule applies. [Channel managers](https://claude.com/docs/claude-tag/concepts/glossary#channel-manager) and on-call members can make limited changes to some Bundles.

## Organizations with restricted changes

Some Claude organizations can’t add repositories, plugins, credentials, or domain entries to a Bundle, so they might be unable to add back what they remove. The response depends on your organization and on the request:

* **Replacing repositories or plugins:** Use the following table’s column for whether the request adds or only removes.
* **Adding or updating a credential or domain entry:** Use the column for a request that adds, even if the request narrows or blocks access.
* **Deleting a credential or domain entry:** These restrictions don’t prevent it, although an organization that uses CMEK can get a `403`.

If more than one row describes your Claude organization, the first one determines the response.

| Your organization | A request that adds | A request that only removes |
| ----- | ----- | ----- |
| Has a restricted compliance configuration, such as zero data retention | `403` `compliance_configuration_restricted` | The same `403`, as for every `POST` |
| Uses a [customer-managed encryption key](https://platform.claude.com/docs/en/manage-claude/cmek) (CMEK) | `403` `compliance_configuration_restricted`, `400` `cmek_operation_unsupported`, or `400` `cmek_not_ruled_out` | Can return `403` |
| Is approved for CMEK or has a setup in which Anthropic can’t rule out such a key | `400` `cmek_not_ruled_out` | Allowed |
| Stores its data outside the US | `503` on every try | Allowed |
| Isn’t enabled to run Claude’s sessions in the cloud | Can return `403` `remote_sessions_not_enabled` | Allowed |

The API refuses a request that both adds and removes as a whole. These checks don’t apply to reads, but an organization that uses CMEK can get a `403` with no `error_code` on any request. To find out what your organization can change, ask your Anthropic account team.
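This minimal sketch encodes the table as a first-match lookup for replacing repositories or plugins. The trait names and `likely_response` are hypothetical, and the strings summarize the table’s cells rather than exact response bodies.

```python
# Rows in table order: (hypothetical trait, request that adds, request that only removes).
ROWS = [
    (
        "restricted_compliance",
        "403 compliance_configuration_restricted",
        "403 compliance_configuration_restricted",
    ),
    ("uses_cmek", "403 or 400 (see the table for the codes)", "can return 403"),
    ("cmek_possible", "400 cmek_not_ruled_out", "allowed"),
    ("data_outside_us", "503", "allowed"),
    ("no_cloud_sessions", "can return 403 remote_sessions_not_enabled", "allowed"),
]


def likely_response(traits: set[str], adds: bool) -> str:
    """Hypothetical lookup. Pass adds=True if the request adds anything at all."""
    for trait, on_add, on_remove in ROWS:
        if trait in traits:
            # The first matching row determines the response.
            return on_add if adds else on_remove
    return "no restriction from this table"


traits = {"data_outside_us", "cmek_possible"}
print(likely_response(traits, adds=True))  # 400 cmek_not_ruled_out
print(likely_response(traits, adds=False))  # allowed
```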