---
title: Claude Tag channel and workspace rules
url: https://platform.claude.com/docs/en/manage-claude/claude-tag-api/channel-rules
description: "Rules for Slack channels and workspaces in the Claude Tag API: setup, lookups, objects, ID changes, channel removal, Enterprise Grid, and group direct messages."
featureMetadata:
  status: beta
  betaHeader: experimental-claude-tag-2026-10-21
---

> **Beta:** The Claude Tag API is available to Claude Enterprise organizations only.

## Setup and ownership

A channel or workspace is set up when Claude Tag holds a settings record for it. Only then does it have an ID in the [Claude Tag API](https://platform.claude.com/docs/en/manage-claude/claude-tag-api) and appear in the API’s lists. Slack, not this API, holds the full list of a workspace’s channels.

An organization owner connects a Slack workspace to your organization in claude.ai. While that connection is active, your organization owns the workspace and its channels. A channel or workspace that you don’t own returns the same `404` as one that doesn’t exist.

### Workspace setup

A workspace is set up when an owner connects it. When an owner connects an [Enterprise Grid](https://platform.claude.com/docs/en/manage-claude/claude-tag-api/channel-rules#enterprise-grid), up to 200 of its workspaces are set up shortly afterward.

Either of these events sets up a workspace that you own but that isn’t set up yet:

* Claude’s first use in it
* Your first [Set Up Slack Channel](https://platform.claude.com/docs/en/api/beta/organization/claude_tag/slack_channels/create) request for a channel in it

No other endpoint sets up a workspace, and no endpoint removes one.

### Channel setup

A channel is set up in one of these ways:

* A person sets it up in claude.ai.
* Claude is first used in it, which usually happens when a person adds Claude to the channel in Slack.
* You call Set Up Slack Channel, which requires Slack’s own workspace and channel IDs.

For a channel that’s already set up, Set Up Slack Channel applies any settings that you send, leaves the others unchanged, and returns the channel. The status is `200`, the same as for a new setup.
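The following in-memory model is a minimal sketch of that rule, not the API’s implementation. The `records` store, the `set_up_channel` function, and the Slack IDs are hypothetical.

```python
# Hypothetical in-memory model of the setup rule, not the API's implementation.
records = {}  # (workspace_id, channel_id) -> stored settings


def set_up_channel(workspace_id, channel_id, settings=None):
    """Create the record if it's missing, then apply only the settings sent."""
    stored = records.setdefault((workspace_id, channel_id), {})
    stored.update(settings or {})
    # The status is 200 whether or not the record already existed.
    return 200, dict(stored)


# Hypothetical Slack IDs.
set_up_channel("T0EXAMPLE", "C0EXAMPLE", {"enabled": True, "instructions": "Be brief."})
status, stored = set_up_channel("T0EXAMPLE", "C0EXAMPLE", {"enabled": False})
print(status, stored)  # 200 {'enabled': False, 'instructions': 'Be brief.'}
```

Because both cases return `200`, look the channel up first if you need to know whether it was already set up.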

## Lookups by Slack ID

To find a channel’s or workspace’s ID in this API, filter a list by Slack’s own IDs:

| Request | Query parameters |
| ----- | ----- |
| [List Slack Workspaces](https://platform.claude.com/docs/en/api/beta/organization/claude_tag/slack_workspaces/list) | `slack_workspace_id` (java: `slackWorkspaceId`; php: `slackWorkspaceID`; csharp, go: `SlackWorkspaceID`) |
| [List Slack Channels](https://platform.claude.com/docs/en/api/beta/organization/claude_tag/slack_channels/list) | `slack_workspace_id` (required; java: `slackWorkspaceId`; php: `slackWorkspaceID`; csharp, go: `SlackWorkspaceID`) and `slack_channel_id` (java: `slackChannelId`; php: `slackChannelID`; csharp, go: `SlackChannelID`) |

When you send every parameter listed for it, either request gives one of these results:

* **One item:** The channel or workspace is set up.
* **An empty list:** It isn’t set up under those IDs. A channel shared with a whole Grid might be [stored under the Grid’s ID](https://platform.claude.com/docs/en/manage-claude/claude-tag-api/channel-rules#grid-channels).
* **A `404` error:** The workspace isn’t yours or is one of the [Grid workspaces that aren’t set up](https://platform.claude.com/docs/en/manage-claude/claude-tag-api/channel-rules#grid-workspaces-not-set-up).
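A minimal sketch of a channel lookup that handles all three results. It assumes that the list path is the retrieve path without the trailing ID, and that the response holds its items in `data` with each item’s ID in `id`. Check both against the API reference. The function names and result labels are hypothetical.

```python
import json
import os
import urllib.error
import urllib.parse
import urllib.request

# Assumption: the list path is the retrieve path without the trailing ID.
LIST_URL = "https://api.anthropic.com/v1/organizations/claude_tag/slack_channels"


def build_lookup_url(workspace_id, channel_id):
    """Build the list URL, filtered by Slack's own IDs."""
    query = urllib.parse.urlencode(
        {"slack_workspace_id": workspace_id, "slack_channel_id": channel_id}
    )
    return f"{LIST_URL}?{query}"


def classify_lookup(status, body):
    """Map a response to a (hypothetical label, API ID or None) pair."""
    if status == 404:
        return "not_owned_or_grid_workspace_not_set_up", None
    items = body["data"]  # Assumption: items are under "data".
    if not items:
        return "not_set_up_under_these_ids", None
    return "set_up", items[0]["id"]  # Assumption: the ID field is "id".


def look_up_channel(workspace_id, channel_id):
    """Send the lookup and classify it; errors other than 404 propagate."""
    request = urllib.request.Request(
        build_lookup_url(workspace_id, channel_id),
        headers={
            "x-api-key": os.environ["ANTHROPIC_API_KEY"],
            "anthropic-version": "2026-10-21",
            "anthropic-beta": "experimental-claude-tag-2026-10-21",
        },
    )
    try:
        with urllib.request.urlopen(request) as response:
            return classify_lookup(response.status, json.load(response))
    except urllib.error.HTTPError as error:
        if error.code == 404:
            return classify_lookup(404, None)
        raise
```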

## Channel object

A channel object holds its IDs, its [settings and their sources](https://platform.claude.com/docs/en/manage-claude/claude-tag-api/setting-values#stored-and-inherited), and when it was set up and last changed. In its JSON, `type` is `slack_channel`, and `slack` holds Slack’s own `workspace_id` and `channel_id`.

(See `beta_claude_tag_slack_channel` on `beta/organization/claude_tag/slack_channels` in [the API reference](https://platform.claude.com/docs/en/api/beta/organization/claude_tag/slack_channels#beta_claude_tag_slack_channel).)

[Get Slack Channel](https://platform.claude.com/docs/en/api/beta/organization/claude_tag/slack_channels/retrieve) takes the `slch_` ID from a lookup. Without `include_inherited` (java, php: `includeInherited`; csharp, go: `IncludeInherited`), it returns stored values, so an inherited setting is `null` in the JSON. To learn whether Claude is on, [read what applies in a channel](https://platform.claude.com/docs/en/manage-claude/claude-tag-api/audit#read-what-applies).

This request reads a channel’s stored values with the [Enterprise Admin API key](https://platform.claude.com/docs/en/manage-claude/claude-tag-api#prerequisites) in `ANTHROPIC_API_KEY`:

<CodeGroup>
  ```bash cURL
  curl "https://api.anthropic.com/v1/organizations/claude_tag/slack_channels/slch_011CZkZmRt4vNq8sHbYw2KdX" \
    -H "x-api-key: $ANTHROPIC_API_KEY" \
    -H "anthropic-version: 2026-10-21" \
    -H "anthropic-beta: experimental-claude-tag-2026-10-21"
  ```

  ```bash CLI
  ant beta:organization:claude-tag:slack-channels retrieve \
    --id slch_011CZkZmRt4vNq8sHbYw2KdX
  ```

  ```python Python
  import anthropic

  client = anthropic.Anthropic()

  channel = client.beta.organization.claude_tag.slack_channels.retrieve(
      "slch_011CZkZmRt4vNq8sHbYw2KdX"
  )

  print(channel.settings.enabled)
  ```

  ```typescript TypeScript
  import Anthropic from "@anthropic-ai/sdk";

  const client = new Anthropic();

  const channel = await client.beta.organization.claudeTag.slackChannels.retrieve(
    "slch_011CZkZmRt4vNq8sHbYw2KdX"
  );

  console.log(channel.settings.enabled);
  ```

  ```csharp C#
  using System;
  using Anthropic;

  AnthropicClient client = new();

  var channel = await client.Beta.Organization.ClaudeTag.SlackChannels.Retrieve(
      "slch_011CZkZmRt4vNq8sHbYw2KdX"
  );

  Console.WriteLine(channel.Settings.Enabled);
  ```

  ```go Go
  package main

  import (
  	"context"
  	"fmt"
  	"log"

  	"github.com/anthropics/anthropic-sdk-go/v2"
  )

  func main() {
  	client := anthropic.NewClient()

  	channel, err := client.Beta.Organization.ClaudeTag.SlackChannels.Get(
  		context.Background(),
  		"slch_011CZkZmRt4vNq8sHbYw2KdX",
  		anthropic.BetaOrganizationClaudeTagSlackChannelGetParams{},
  	)
  	if err != nil {
  		log.Fatal(err)
  	}

  	fmt.Println(channel.Settings.Enabled)
  }
  ```

  ```java Java
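  import com.anthropic.client.AnthropicClient;
  import com.anthropic.client.okhttp.AnthropicOkHttpClient;

  void main() {
      AnthropicClient client = AnthropicOkHttpClient.fromEnv();

      var channel = client.beta().organization().claudeTag().slackChannels()
          .retrieve("slch_011CZkZmRt4vNq8sHbYw2KdX");

      IO.println(channel.settings().enabled().orElse(null));
  }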
  ```

  ```php PHP
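  <?php
  require_once __DIR__ . '/vendor/autoload.php'; // Assumes a Composer install.

  use Anthropic\Client;

  $client = new Client();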

  $channel = $client->beta->organization->claudeTag->slackChannels->retrieve(
      id: 'slch_011CZkZmRt4vNq8sHbYw2KdX',
  );

  echo json_encode($channel->settings->enabled) . "\n";
  ```

  ```ruby Ruby
  require "anthropic"

  client = Anthropic::Client.new

  channel_id = "slch_011CZkZmRt4vNq8sHbYw2KdX"
  channel = client.beta.organization.claude_tag.slack_channels.retrieve(channel_id)

  puts channel.settings.enabled
  ```

  ```rust Rust
  // cargo add anthropic --features admin
  let client = Client::from_env()?;

  let channel = client
      .beta()
      .organization()
      .claude_tag()
      .slack_channels()
      .retrieve("slch_011CZkZmRt4vNq8sHbYw2KdX")
      .await?;

  match channel.settings.enabled {
      Some(enabled) => println!("{enabled}"),
      None => println!("not set"),
  }
  ```
</CodeGroup>
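A stored `null` isn’t the same as off. This sketch builds the request with or without inherited values and labels a stored `enabled` value. It assumes that `include_inherited` is a query parameter that accepts `true`. Both function names and the labels are hypothetical.

```python
import urllib.parse
import urllib.request

BASE_URL = "https://api.anthropic.com/v1/organizations/claude_tag/slack_channels"


def build_get_request(channel_id, api_key, include_inherited=False):
    """Build, but don't send, a Get Slack Channel request."""
    url = f"{BASE_URL}/{channel_id}"
    if include_inherited:
        # Assumption: a query parameter whose value is the string "true".
        url += "?" + urllib.parse.urlencode({"include_inherited": "true"})
    return urllib.request.Request(
        url,
        headers={
            "x-api-key": api_key,
            "anthropic-version": "2026-10-21",
            "anthropic-beta": "experimental-claude-tag-2026-10-21",
        },
    )


def describe_stored_enabled(channel):
    """Label the stored value; JSON null parses to None in Python."""
    enabled = channel["settings"]["enabled"]
    if enabled is None:
        return "not stored on this channel"
    return "on" if enabled else "off"


print(describe_stored_enabled({"settings": {"enabled": None}}))  # not stored on this channel
```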

### When `updated_at` moves

A channel’s `updated_at` (java, php: `updatedAt`; csharp, go: `UpdatedAt`) moves when a setting changes through this API, in claude.ai, or in Slack. It can also move for a change that no response shows. Treat a later value as a reason to read the channel again, not as proof that a setting changed.

Two kinds of change can leave `updated_at` as it was:

* **Bundle attachment:** Attaching or detaching a [Claude Tag Bundle](https://platform.claude.com/docs/en/manage-claude/claude-tag-api/bundles) doesn’t move it by itself. To track attachments, [see where a Bundle is attached](https://platform.claude.com/docs/en/manage-claude/claude-tag-api/audit#bundle-attachments).
* **Reply mode:** It might not move when a person changes the [reply mode](https://platform.claude.com/docs/en/manage-claude/claude-tag-api/setting-values#reply-mode) of a channel shared across workspaces of an Enterprise Grid.
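One way to apply these rules is to let `updated_at` trigger a read and let a comparison of the settings decide whether anything changed. This sketch assumes RFC 3339 timestamps. The function names and sample values are hypothetical.

```python
from datetime import datetime


def parse_timestamp(value):
    # Assumption: RFC 3339. Replacing "Z" keeps this working before Python 3.11.
    return datetime.fromisoformat(value.replace("Z", "+00:00"))


def should_reread(cached_updated_at, latest_updated_at):
    """A later value is a reason to read again, not proof of a change."""
    return parse_timestamp(latest_updated_at) > parse_timestamp(cached_updated_at)


def changed_settings(old, new):
    """Return the names of settings whose values differ, in sorted order."""
    return sorted(name for name in old.keys() | new.keys() if old.get(name) != new.get(name))


print(should_reread("2026-11-01T09:00:00Z", "2026-11-02T09:00:00Z"))  # True
print(changed_settings({"enabled": True}, {"enabled": True}))  # []
```

This check can miss Bundle attachments and some reply mode changes, so track those separately.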

## Workspace object

A workspace object has the same fields as a channel object. In its JSON, `type` is `slack_workspace`, and `slack` holds only `workspace_id`.

(See `beta_claude_tag_slack_workspace` on `beta/organization/claude_tag/slack_workspaces` in [the API reference](https://platform.claude.com/docs/en/api/beta/organization/claude_tag/slack_workspaces#beta_claude_tag_slack_workspace).)

[Get Slack Workspace](https://platform.claude.com/docs/en/api/beta/organization/claude_tag/slack_workspaces/retrieve) takes the `slws_` ID from a lookup:

<CodeGroup>
  ```bash cURL
  curl "https://api.anthropic.com/v1/organizations/claude_tag/slack_workspaces/slws_011CZkZnWa7xPc3uJfZe5LgT" \
    -H "x-api-key: $ANTHROPIC_API_KEY" \
    -H "anthropic-version: 2026-10-21" \
    -H "anthropic-beta: experimental-claude-tag-2026-10-21"
  ```

  ```bash CLI
  ant beta:organization:claude-tag:slack-workspaces retrieve \
    --id slws_011CZkZnWa7xPc3uJfZe5LgT
  ```

  ```python Python
  import anthropic

  client = anthropic.Anthropic()

  workspace = client.beta.organization.claude_tag.slack_workspaces.retrieve(
      "slws_011CZkZnWa7xPc3uJfZe5LgT"
  )

  print(workspace.settings.instructions)
  ```

  ```typescript TypeScript
  import Anthropic from "@anthropic-ai/sdk";

  const client = new Anthropic();

  const workspace = await client.beta.organization.claudeTag.slackWorkspaces.retrieve(
    "slws_011CZkZnWa7xPc3uJfZe5LgT"
  );

  console.log(workspace.settings.instructions);
  ```

  ```csharp C#
  using System;
  using Anthropic;

  AnthropicClient client = new();

  var workspace = await client.Beta.Organization.ClaudeTag.SlackWorkspaces.Retrieve(
      "slws_011CZkZnWa7xPc3uJfZe5LgT"
  );

  Console.WriteLine(workspace.Settings.Instructions);
  ```

  ```go Go
  package main

  import (
  	"context"
  	"fmt"
  	"log"

  	"github.com/anthropics/anthropic-sdk-go/v2"
  )

  func main() {
  	client := anthropic.NewClient()

  	workspace, err := client.Beta.Organization.ClaudeTag.SlackWorkspaces.Get(
  		context.Background(),
  		"slws_011CZkZnWa7xPc3uJfZe5LgT",
  		anthropic.BetaOrganizationClaudeTagSlackWorkspaceGetParams{},
  	)
  	if err != nil {
  		log.Fatal(err)
  	}

  	fmt.Println(workspace.Settings.Instructions)
  }
  ```

  ```java Java
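  import com.anthropic.client.AnthropicClient;
  import com.anthropic.client.okhttp.AnthropicOkHttpClient;

  void main() {
      AnthropicClient client = AnthropicOkHttpClient.fromEnv();

      var workspace = client.beta().organization().claudeTag().slackWorkspaces()
          .retrieve("slws_011CZkZnWa7xPc3uJfZe5LgT");

      IO.println(workspace.settings().instructions().orElse(null));
  }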
  ```

  ```php PHP
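  <?php
  require_once __DIR__ . '/vendor/autoload.php'; // Assumes a Composer install.

  use Anthropic\Client;

  $client = new Client();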

  $workspace = $client->beta->organization->claudeTag->slackWorkspaces->retrieve(
      id: 'slws_011CZkZnWa7xPc3uJfZe5LgT',
  );

  echo "{$workspace->settings->instructions}\n";
  ```

  ```ruby Ruby
  require "anthropic"

  client = Anthropic::Client.new

  workspace_id = "slws_011CZkZnWa7xPc3uJfZe5LgT"
  workspace = client.beta.organization.claude_tag.slack_workspaces.retrieve(workspace_id)

  puts workspace.settings.instructions
  ```

  ```rust Rust
  // cargo add anthropic --features admin
  let client = Client::from_env()?;

  let workspace = client
      .beta()
      .organization()
      .claude_tag()
      .slack_workspaces()
      .retrieve("slws_011CZkZnWa7xPc3uJfZe5LgT")
      .await?;

  println!(
      "{}",
      workspace.settings.instructions.as_deref().unwrap_or("none")
  );
  ```
</CodeGroup>

## When an ID changes

Only two events change a `slch_` or `slws_` ID. After either one, the old ID returns `404`:

* **Removal:** The channel or workspace is removed and set up again.
* **Replacement:** Someone sets a channel up again in claude.ai while [read-only mode](https://platform.claude.com/docs/en/manage-claude/claude-tag-api/read-only-mode) is off, which can replace its record.

Only a channel that meets both of these conditions can be replaced:

* **Set up with no settings:** For example, it was set up by Claude’s first use, by adding Claude in Slack, or by a request with no settings.
* **Nothing stored since:** Nobody has since stored a setting on it or attached a Bundle to it. The model that a [code channel](https://platform.claude.com/docs/en/manage-claude/claude-tag-api/setting-values#code-channels) starts with doesn’t count as stored. Neither does a reply mode that a person chose in Slack, even when a read returns it.
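The replacement conditions can be sketched as a predicate. `ChannelHistory`, its fields, and the change labels are hypothetical: they stand for history that you track yourself, not fields that the API returns.

```python
from dataclasses import dataclass, field

# Hypothetical labels for the two changes that don't count as stored.
NOT_COUNTED = {"code_channel_starting_model", "reply_mode_chosen_in_slack"}


@dataclass
class ChannelHistory:
    """Hypothetical record of what has happened to a channel."""

    set_up_with_settings: bool
    later_changes: set = field(default_factory=set)
    bundle_attached_since: bool = False


def can_be_replaced(history, read_only_mode):
    """Return True if a new setup in claude.ai could replace the record."""
    if read_only_mode or history.set_up_with_settings:
        return False
    # Ignore the changes that don't count, then require that nothing remains.
    stored_since = history.later_changes - NOT_COUNTED
    return not stored_since and not history.bundle_attached_since


history = ChannelHistory(False, {"reply_mode_chosen_in_slack"})
print(can_be_replaced(history, read_only_mode=False))  # True
```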

Key your records by Slack’s own IDs so that you can look a channel up again. To check an old ID, see [A stored channel or workspace ID returns `404`](https://platform.claude.com/docs/en/manage-claude/claude-tag-api/troubleshooting#stored-id-404) in Claude Tag API troubleshooting.
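A minimal sketch of records keyed by Slack’s IDs, with a fresh lookup when a stored ID stops working. `get_channel` and `look_up` are hypothetical callables that wrap Get Slack Channel and List Slack Channels. The sketch assumes that `get_channel` returns `None` on a `404` and that `look_up` returns `None` when it finds nothing.

```python
def read_channel(ids, workspace_id, channel_id, get_channel, look_up):
    """Read a channel, refreshing the cached API ID if it has changed."""
    key = (workspace_id, channel_id)
    api_id = ids.get(key)
    if api_id is not None:
        channel = get_channel(api_id)  # Assumption: None means 404.
        if channel is not None:
            return channel
        del ids[key]  # The stored ID is stale.

    api_id = look_up(workspace_id, channel_id)  # Assumption: None means not found.
    if api_id is None:
        return None
    ids[key] = api_id
    return get_channel(api_id)


# Hypothetical data: the channel was set up again under a new ID.
live = {"slch_new": {"id": "slch_new"}}
ids = {("T0EXAMPLE", "C0EXAMPLE"): "slch_old"}
channel = read_channel(ids, "T0EXAMPLE", "C0EXAMPLE", live.get, lambda w, c: "slch_new")
print(channel)  # {'id': 'slch_new'}
```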

## Channel removal rules

A request to [remove a channel from Claude Tag](https://platform.claude.com/docs/en/manage-claude/claude-tag-api/remove-a-channel) usually requires Claude to be off in that channel. An organization with a [restricted compliance configuration](https://platform.claude.com/docs/en/manage-claude/claude-tag-api/troubleshooting#compliance-configuration-restricted), such as zero data retention, can’t turn Claude off through the API. For such an organization, the request removes the channel even while Claude is on.

A request removes nothing in these cases:

| Case | Result | What to do |
| ----- | ----- | ----- |
| The channel is a [group direct message](https://platform.claude.com/docs/en/manage-claude/claude-tag-api/channel-rules#group-direct-messages). | `400` with no `error_code` | Skip it. |
| The channel has certain settings that an organization owner manages in claude.ai, such as a [restricted runner pool](https://platform.claude.com/docs/en/manage-claude/claude-tag-api/setting-values#restricted-pools). | `400` with no `error_code` | Ask an organization owner to remove the channel in claude.ai. |
| Claude is on by the channel’s own setting or an inherited one. | `400` with `slack_channel_enabled` | Turn Claude off on the channel itself, not its workspace. |
| The API can’t read the settings that it needs to check whether Claude is on. | `503` | Send the request again. |

Both `400` cases with no `error_code` apply to every organization, whether Claude is on or off.
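The removal cases can be sketched as a dispatch on the status and `error_code`. The function name and action labels are hypothetical, and treating any `2xx` status as a successful removal is an assumption.

```python
def next_step_after_removal(status, error_code=None):
    """Map a removal response to a hypothetical action label."""
    if 200 <= status < 300:
        return "done"  # Assumption: any 2xx status means the channel was removed.
    if status == 503:
        return "retry"
    if status == 400 and error_code == "slack_channel_enabled":
        return "turn_claude_off_on_channel"
    if status == 400 and error_code is None:
        # A group direct message and owner-managed settings look the same here.
        return "read_error_message"
    return "unexpected"


print(next_step_after_removal(400, "slack_channel_enabled"))  # turn_claude_off_on_channel
```

The status alone can’t separate the two `400` cases with no `error_code`, so the sketch defers to the error message, which identifies a group direct message.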

A channel’s plugins, skills, and channel managers don’t stop a removal. See [what a removal deletes](https://platform.claude.com/docs/en/manage-claude/claude-tag-api/remove-a-channel#after-removal).

### Channel reset

To reset a channel but keep its sessions and memory, [clear each setting](https://platform.claude.com/docs/en/manage-claude/claude-tag-api/settings#clear-a-setting) except a [reply mode](https://platform.claude.com/docs/en/manage-claude/claude-tag-api/setting-values#reply-mode), which you can’t clear. If the request returns `runner_pool_restricted`, resend it without the environment setting. After a reset, the channel inherits whether Claude is on. To also remove its own Bundle attachments, [detach each Bundle](https://platform.claude.com/docs/en/manage-claude/claude-tag-api/bundles#detach).
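A minimal sketch of the reset and its retry. The environment setting is named `environment_id`. Leave the reply mode out of `setting_names`, because you can’t clear it. `send_update` is a hypothetical callable that clears the named settings and returns the `error_code`, or `None` on success.

```python
def reset_channel(setting_names, send_update):
    """Clear the named settings; return the final error code."""
    error_code = send_update(setting_names)
    if error_code == "runner_pool_restricted":
        # Resend without the environment setting.
        retry = [name for name in setting_names if name != "environment_id"]
        error_code = send_update(retry)
    return error_code


sent = []


def fake_update(setting_names):
    """Hypothetical stand-in that rejects any change to the environment."""
    sent.append(setting_names)
    return "runner_pool_restricted" if "environment_id" in setting_names else None


result = reset_channel(["enabled", "environment_id"], fake_update)
print(result, sent[-1])  # None ['enabled']
```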

## Enterprise Grid

A Slack Enterprise Grid groups several workspaces under one company. The Grid itself isn’t a resource of this API and has no ID in it.

While your organization has an active connection to a Grid, it also owns every workspace in the Grid that no other organization has connected. Once such a workspace is set up, the API treats it like any other.

### Workspaces that aren’t set up

Until it’s set up, a workspace that you own only through a Grid returns `404` when you:

* Filter List Slack Workspaces by [Slack’s own ID](https://platform.claude.com/docs/en/manage-claude/claude-tag-api/rules-and-limits#ids) for it
* List its channels
* Look up a channel in it that isn’t set up

You can still set up a channel in that workspace. Doing so also sets the workspace up with no settings.
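A lookup’s `404` doesn’t tell you whether the workspace is yours. This sketch follows that `404` with a setup request and returns `None` if setup also returns `404`. `look_up` and `set_up` are hypothetical callables that each return a status and a parsed result.

```python
def set_up_after_404(workspace_id, channel_id, look_up, set_up):
    """Return the channel, or None if nothing was found or set up."""
    status, items = look_up(workspace_id, channel_id)
    if status == 200:
        # An empty list is left to the caller, who may need to check the Grid's ID.
        return items[0] if items else None
    if status != 404:
        raise RuntimeError(f"lookup failed with status {status}")

    status, channel = set_up(workspace_id, channel_id)
    if status == 404:
        return None  # Check the conditions for channel setup in troubleshooting.
    if status != 200:
        raise RuntimeError(f"setup failed with status {status}")
    return channel


# Hypothetical Grid workspace that isn't set up yet.
channel = set_up_after_404(
    "T0EXAMPLE",
    "C0EXAMPLE",
    look_up=lambda w, c: (404, None),
    set_up=lambda w, c: (200, {"id": "slch_example"}),
)
print(channel)  # {'id': 'slch_example'}
```

Send the setup request only when you want the channel set up, because it also sets up the workspace and no endpoint removes a workspace.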

### Channels stored under the Grid’s ID

A channel shared with a whole Grid can be stored under the Grid’s own Slack ID instead of a workspace’s ID. A Grid’s ID is its [Slack org ID](https://slack.com/help/articles/221769328-Locate-your-Slack-URL-or-ID), which starts with `E`. Such a channel has the Grid’s ID as its `slack.workspace_id` (java: `slack.workspaceId`; php: `slack.workspaceID`; csharp, go: `Slack.WorkspaceID`). To get those channels, call [List Slack Channels](https://platform.claude.com/docs/en/api/beta/organization/claude_tag/slack_channels/list) with the Grid’s ID as `slack_workspace_id` (java: `slackWorkspaceId`; php: `slackWorkspaceID`; csharp, go: `SlackWorkspaceID`).
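A minimal sketch of a lookup that tries the workspace’s ID first and then falls back to the Grid’s ID. `list_channels` is a hypothetical callable that wraps List Slack Channels and returns its items as a list. The sample IDs are also hypothetical.

```python
def find_channel(list_channels, workspace_id, channel_id, grid_id=None):
    """Return the first match under the workspace's ID, then the Grid's ID."""
    if grid_id is not None and not grid_id.startswith("E"):
        raise ValueError("a Grid's ID starts with E")
    for owner_id in (workspace_id, grid_id):
        if owner_id is None:
            continue
        items = list_channels(slack_workspace_id=owner_id, slack_channel_id=channel_id)
        if items:
            return items[0]
    return None


def fake_list(slack_workspace_id, slack_channel_id):
    """Hypothetical stand-in with one channel stored under the Grid's ID."""
    stored = {("E0EXAMPLE", "C0EXAMPLE"): [{"id": "slch_example"}]}
    return stored.get((slack_workspace_id, slack_channel_id), [])


print(find_channel(fake_list, "T0EXAMPLE", "C0EXAMPLE", grid_id="E0EXAMPLE"))  # {'id': 'slch_example'}
```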

### Settings stored on a Grid

A channel stored under the Grid’s ID inherits any settings that an owner stored on the Grid itself. The [setting’s source](https://platform.claude.com/docs/en/manage-claude/claude-tag-api/setting-values#sources) labels them as coming from a `slack_workspace`, but Get Slack Workspace returns `404` for that source’s ID. Look in claude.ai for those settings.

## Group direct messages

A group direct message’s Slack ID has the same form as a channel’s. When Claude is used in one, it’s set up like a channel: it has an ID, is listed, and can be read. No field marks it as a group direct message, but the error message for a rejected change identifies it as one.

| Request | Result |
| ----- | ----- |
| Send a setup request for one that isn’t set up | `400` |
| Send a setup request with no settings object for one that’s already set up | `200`, as for a read |
| Send settings in a setup request or an update | `400` |
| Attach a Bundle | `400` |
| Detach a Bundle that a person attached | Allowed |
| Remove it | `400` |
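Because no field marks a group direct message, a bulk update can’t filter these out in advance. This sketch collects each `400` and its message for review instead of stopping. `send_update` is a hypothetical callable that returns a status and a message, and the sample IDs and message text are placeholders, not the API’s wording.

```python
def update_all(channel_ids, settings, send_update):
    """Update each channel; return the updated IDs and the rejection messages."""
    updated, rejected = [], {}
    for channel_id in channel_ids:
        status, message = send_update(channel_id, settings)
        if status == 200:  # Assumption: a successful update returns 200.
            updated.append(channel_id)
        elif status == 400:
            # Other problems can also return 400, so keep the message to review.
            rejected[channel_id] = message
        else:
            raise RuntimeError(f"{channel_id}: status {status}")
    return updated, rejected


def fake_update(channel_id, settings):
    """Hypothetical stand-in in which slch_b is a group direct message."""
    return (400, "placeholder message") if channel_id == "slch_b" else (200, None)


updated, rejected = update_all(["slch_a", "slch_b"], {"enabled": False}, fake_update)
print(updated, rejected)  # ['slch_a'] {'slch_b': 'placeholder message'}
```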