---
title: Claude Tag credential fields and rules
url: https://platform.claude.com/docs/en/manage-claude/claude-tag-api/credential-rules
description: Endpoints, fields, and types for a Bundle's credentials, with limits and the rules for hosts, paths, updates, and read-only credentials.
featureMetadata:
  status: beta
  betaHeader: experimental-claude-tag-2026-10-21
---

> **Beta:** The Claude Tag API is available to Claude Enterprise organizations only.

These fields and rules apply when you [manage a Claude Tag Bundle’s credentials](https://platform.claude.com/docs/en/manage-claude/claude-tag-api/credentials). For each error code and its fix, see [Claude Tag API troubleshooting](https://platform.claude.com/docs/en/manage-claude/claude-tag-api/troubleshooting#credential-errors).

## Credential endpoints

Each URL starts with `https://api.anthropic.com/v1/organizations/claude_tag/bundles/{bundle_id}`. Send an [Enterprise Admin API key](https://platform.claude.com/docs/en/manage-claude/claude-tag-api/rules-and-limits#scopes) and the [Claude Tag API headers](https://platform.claude.com/docs/en/manage-claude/claude-tag-api/rules-and-limits#clients-and-headers).

| Request | What it does |
| ----- | ----- |
| `POST /credentials` | Adds a credential and returns it |
| `GET /credentials` | Returns the Bundle’s credentials as a [paginated list](https://platform.claude.com/docs/en/manage-claude/claude-tag-api/rules-and-limits#pagination) |
| `GET /credentials/{credential_id}` | Returns one credential |
| `POST /credentials/{credential_id}` | Updates a credential and returns it |
| `DELETE /credentials/{credential_id}` | Deletes a credential and returns its ID in `bundle_credential_id` (java: `bundleCredentialId`; php: `bundleCredentialID`; csharp, go: `BundleCredentialID`) |
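
As a minimal sketch, this helper shows how the base URL, the paths in the table, and the headers fit together. The `credential_request` function and the `apc_EXAMPLE` ID are hypothetical, and the header values are copied from this page’s cURL samples.

```python
import json
import urllib.request

BASE_URL = "https://api.anthropic.com/v1/organizations/claude_tag/bundles"


def credential_request(method, bundle_id, api_key, credential_id=None, body=None):
    """Hypothetical helper: build, but don't send, a credential request."""
    url = f"{BASE_URL}/{bundle_id}/credentials"
    if credential_id is not None:
        url += f"/{credential_id}"

    headers = {
        "x-api-key": api_key,
        "anthropic-version": "2026-10-21",
        "anthropic-beta": "experimental-claude-tag-2026-10-21",
    }
    data = None
    if body is not None:
        # Only the add and update requests carry a JSON body
        headers["content-type"] = "application/json"
        data = json.dumps(body).encode("utf-8")

    return urllib.request.Request(url, data=data, headers=headers, method=method)


# An update is a POST to the credential's own URL (apc_EXAMPLE is a made-up ID)
rename = credential_request(
    "POST",
    "capp_011CZkZjLP1cWxj5EtMmdgbq",
    "YOUR_API_KEY",
    credential_id="apc_EXAMPLE",
    body={"display_name": "Reports"},
)
print(rename.get_method(), rename.full_url)
```

To send the request, pass it to `urllib.request.urlopen`.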

## Credential fields

A request that adds a credential takes these fields. If the API refuses any field, it stores nothing.

| Field | Type | Description |
| ----- | ----- | ----- |
| `display_name` (java, php: `displayName`; csharp, go: `DisplayName`) | String | Required. A name on one line. It can’t be blank or contain `sk-ant-`. |
| `allowed_hosts` (java, php: `allowedHosts`; csharp, go: `AllowedHosts`) | List of strings | Required. The [hosts that get the credential](https://platform.claude.com/docs/en/manage-claude/claude-tag-api/credential-rules#hosts-and-paths). |
| `path_prefixes` (java, php: `pathPrefixes`; csharp, go: `PathPrefixes`) | List of strings | Optional. The paths that get the credential. Defaults to every path. |
| `auth` (csharp, go: `Auth`) | Object | Required. The secret and settings for one of the [credential types](https://platform.claude.com/docs/en/manage-claude/claude-tag-api/credential-rules#types). |

A credential in a response has the same fields, but its `auth` (csharp, go: `Auth`) omits every field that this page marks as secret. It also has these fields:

| Field | Type | Description |
| ----- | ----- | ----- |
| `type` (csharp, go: `Type`; java: `_type()`) | String | Always `bundle_credential`. |
| `id` (csharp, go: `ID`) | String | The credential’s ID, which starts with `apc_`. |
| `bundle_id` (java: `bundleId`; php: `bundleID`; csharp, go: `BundleID`) | String | The Bundle’s ID. |
| `read_only` (java, php: `readOnly`; csharp, go: `ReadOnly`) | Boolean | `true` for a [read-only credential](https://platform.claude.com/docs/en/manage-claude/claude-tag-api/credential-rules#read-only). |
| `last_used_at` (java, php: `lastUsedAt`; csharp, go: `LastUsedAt`) | RFC 3339 timestamp | When the credential was last used. It’s `null` (python, rust: `None`; ruby: `nil`; java: `Optional.empty()`; go: `time.Time{}`) before the first use and can lag behind the latest one. |
| `created_at` (java, php: `createdAt`; csharp, go: `CreatedAt`), `updated_at` (java, php: `updatedAt`; csharp, go: `UpdatedAt`) | RFC 3339 timestamp | When the credential was added and last changed. |
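
One way to use the timestamps is to find credentials that look idle. This sketch assumes you already parsed the response into dictionaries. The `idle_credentials` function, the 90-day cutoff, and the sample IDs and dates are made up for illustration.

```python
from datetime import datetime, timedelta, timezone


def idle_credentials(credentials, now, max_idle):
    """Hypothetical helper: return the IDs of credentials idle longer than max_idle."""
    idle = []
    for credential in credentials:
        # last_used_at is None before the first use, so fall back to created_at
        stamp = credential["last_used_at"] or credential["created_at"]
        # Python versions before 3.11 don't parse the "Z" suffix
        seen = datetime.fromisoformat(stamp.replace("Z", "+00:00"))
        if now - seen > max_idle:
            idle.append(credential["id"])
    return idle


# Made-up sample data with only the fields that the helper reads
sample = [
    {"id": "apc_A", "created_at": "2027-01-01T00:00:00Z", "last_used_at": None},
    {
        "id": "apc_B",
        "created_at": "2027-01-01T00:00:00Z",
        "last_used_at": "2027-05-20T12:00:00Z",
    },
]
today = datetime(2027, 6, 1, tzinfo=timezone.utc)
print(idle_credentials(sample, today, timedelta(days=90)))  # ['apc_A']
```

Because `last_used_at` can lag, treat the result as a list to review, not a list to delete.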

## Credential types

The API can add, update, and delete four types of credentials. Set `auth.type` to the type’s name, and put the type’s fields beside it in `auth` (csharp, go: `Auth`).

When Claude’s request matches one of these credentials, Claude Tag removes any `Authorization` header that Claude sent, even if the credential uses another header.

### `bearer`

A `bearer` credential adds HTTP headers to Claude’s request, replacing any with the same name. Its `headers` (csharp, go: `Headers`) field is a list of objects with these fields:

| Field | Description |
| ----- | ----- |
| `name` (csharp, go: `Name`) | Required. The header’s name, such as `Authorization`. |
| `value` (csharp, go: `Value`) | Required, secret. The header’s whole value, including any scheme, such as `Bearer YOUR_TOKEN`. It can’t start or end with a space. |

Header names are case-insensitive, and a credential can’t use the same name twice. A credential also can’t set these headers:

* `Connection`
* `Content-Length`
* `Host`
* `Keep-Alive`
* `TE`
* `Trailer`
* `Transfer-Encoding`
* `Upgrade`
* Any header that starts with `Proxy-`

For a sample, see [Add a credential](https://platform.claude.com/docs/en/manage-claude/claude-tag-api/credentials#add).
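
The header rules can be modeled locally. In this sketch, `check_bearer_headers` and `apply_bearer` are hypothetical names, `X-Api-Token` is a made-up header, and the code approximates the documented behavior rather than reproducing Claude Tag’s implementation.

```python
FORBIDDEN = {
    "connection",
    "content-length",
    "host",
    "keep-alive",
    "te",
    "trailer",
    "transfer-encoding",
    "upgrade",
}


def check_bearer_headers(headers):
    """Hypothetical pre-check: raise ValueError if a header breaks a rule."""
    seen = set()
    for header in headers:
        name = header["name"].lower()  # names are compared without case
        if name in FORBIDDEN or name.startswith("proxy-"):
            raise ValueError(f"can't set {header['name']}")
        if name in seen:
            raise ValueError(f"repeated header {header['name']}")
        if header["value"] != header["value"].strip(" "):
            raise ValueError(f"{header['name']} starts or ends with a space")
        seen.add(name)


def apply_bearer(request_headers, credential_headers):
    """Hypothetical model of the headers on a request that matches the credential."""
    # Claude's Authorization header goes away even if the credential doesn't set one
    dropped = {h["name"].lower() for h in credential_headers} | {"authorization"}
    result = {k: v for k, v in request_headers.items() if k.lower() not in dropped}
    result.update((h["name"], h["value"]) for h in credential_headers)
    return result


credential_headers = [{"name": "X-Api-Token", "value": "YOUR_TOKEN"}]
check_bearer_headers(credential_headers)

sent = {"Accept": "application/json", "Authorization": "Bearer from-claude"}
print(apply_bearer(sent, credential_headers))
```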

### `basic`

A `basic` credential sends a username and password with HTTP Basic authentication.

| Field | Description |
| ----- | ----- |
| `username` (csharp, go: `Username`) | Required, secret. Some services take their API key here. |
| `password` (csharp, go: `Password`) | Required, secret. It can be an empty string. |
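
This sketch shows a request body for a service that takes its API key as the username, along with the header that HTTP Basic authentication produces from those two fields. The display name, host, and `basic_header` function are hypothetical, and UTF-8 encoding is an assumption.

```python
import base64

# Body for POST /credentials (the name and host are made up)
body = {
    "display_name": "Billing service",
    "allowed_hosts": ["billing.example.com"],
    "auth": {
        "type": "basic",
        "username": "YOUR_API_KEY",
        "password": "",  # required, but it can be empty
    },
}


def basic_header(username, password):
    """Hypothetical helper: Base64-encode "username:password" (assumes UTF-8)."""
    token = base64.b64encode(f"{username}:{password}".encode("utf-8"))
    return "Basic " + token.decode("ascii")


print(basic_header(body["auth"]["username"], body["auth"]["password"]))
```

You send the plain `username` and `password`, not the encoded header value.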

### `gcp_service_account_key`

With a `gcp_service_account_key` credential, Claude Tag gets an access token from Google and adds it to Claude’s request. In `allowed_hosts` (java, php: `allowedHosts`; csharp, go: `AllowedHosts`), list the hosts of the Google APIs that Claude calls. You don’t need to list Google’s token host.

| Field | Description |
| ----- | ----- |
| `key` (csharp, go: `Key`) | Required, secret. The text of a Google Cloud service account’s JSON key file as a string. |
| `scope` (csharp, go: `Scope`) | Required. One or more OAuth scopes, separated by spaces. |
| `subject` (csharp, go: `Subject`) | Optional. The email address of a Google Workspace user to act as. Without it, Claude acts as the service account. |

To use `subject` (csharp, go: `Subject`), the service account needs domain-wide delegation, which a Google Workspace administrator grants.
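
A minimal sketch of an `auth` object with several scopes and a `subject` might look like this. The `gcp_auth` function, the email address, and the stub key text are hypothetical, and the second scope is only an example.

```python
import json


def gcp_auth(key_text, scopes, subject=None):
    """Hypothetical helper: build the auth object for gcp_service_account_key."""
    json.loads(key_text)  # fail early if the key file isn't valid JSON
    auth = {
        "type": "gcp_service_account_key",
        "key": key_text,  # the file's text as a string, not a nested object
        "scope": " ".join(scopes),  # one string, separated by spaces
    }
    if subject is not None:
        # Needs domain-wide delegation; omit it to act as the service account
        auth["subject"] = subject
    return auth


auth = gcp_auth(
    '{"type": "service_account"}',  # stub standing in for a real key file
    [
        "https://www.googleapis.com/auth/devstorage.read_only",
        "https://www.googleapis.com/auth/drive.readonly",
    ],
    subject="reports@example.com",
)
print(auth["scope"])
```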

This request adds a service account key from the file `service-account-key.json`:

<CodeGroup>
  ```bash cURL
  # Requires jq, which turns the key file into a JSON string
  curl -X POST "https://api.anthropic.com/v1/organizations/claude_tag/bundles/capp_011CZkZjLP1cWxj5EtMmdgbq/credentials" \
    -H "content-type: application/json" \
    -H "x-api-key: $ANTHROPIC_API_KEY" \
    -H "anthropic-version: 2026-10-21" \
    -H "anthropic-beta: experimental-claude-tag-2026-10-21" \
    -d @- <<EOF
  {
    "display_name": "Cloud Storage reports",
    "allowed_hosts": ["storage.googleapis.com"],
    "auth": {
      "type": "gcp_service_account_key",
      "key": $(jq -Rs . service-account-key.json),
      "scope": "https://www.googleapis.com/auth/devstorage.read_only"
    }
  }
  EOF
  ```

  ```bash CLI
  ant beta:organization:claude-tag:bundles:credentials create \
    --bundle-id capp_011CZkZjLP1cWxj5EtMmdgbq <<'YAML'
  display_name: Cloud Storage reports
  allowed_hosts: [storage.googleapis.com]
  auth:
    type: gcp_service_account_key
    key: "@./service-account-key.json"
    scope: https://www.googleapis.com/auth/devstorage.read_only
  YAML
  ```

  ```python Python
  from pathlib import Path

  import anthropic

  client = anthropic.Anthropic()

  credential = client.beta.organization.claude_tag.bundles.credentials.create(
      "capp_011CZkZjLP1cWxj5EtMmdgbq",
      display_name="Cloud Storage reports",
      allowed_hosts=["storage.googleapis.com"],
      auth={
          "type": "gcp_service_account_key",
          "key": Path("service-account-key.json").read_text(),
          "scope": "https://www.googleapis.com/auth/devstorage.read_only",
      },
  )

  print(credential.id)
  ```

  ```typescript TypeScript
  import { readFile } from "node:fs/promises";
  import Anthropic from "@anthropic-ai/sdk";

  const client = new Anthropic();

  const credential = await client.beta.organization.claudeTag.bundles.credentials.create(
    "capp_011CZkZjLP1cWxj5EtMmdgbq",
    {
      display_name: "Cloud Storage reports",
      allowed_hosts: ["storage.googleapis.com"],
      auth: {
        type: "gcp_service_account_key",
        key: await readFile("service-account-key.json", "utf8"),
        scope: "https://www.googleapis.com/auth/devstorage.read_only"
      }
    }
  );

  console.log(credential.id);
  ```

  ```csharp C#
  using Anthropic;
  using Anthropic.Models.Beta.Organization.ClaudeTag.Bundles.Credentials;

  AnthropicClient client = new();

  var credential = await client.Beta.Organization.ClaudeTag.Bundles.Credentials.Create(
      "capp_011CZkZjLP1cWxj5EtMmdgbq",
      new()
      {
          DisplayName = "Cloud Storage reports",
          AllowedHosts = ["storage.googleapis.com"],
          Auth = new BetaClaudeTagBundleCredentialGcpServiceAccountKeyAuthParam
          {
              Key = await File.ReadAllTextAsync("service-account-key.json"),
              Scope = "https://www.googleapis.com/auth/devstorage.read_only",
          },
      }
  );

  Console.WriteLine(credential.ID);
  ```

  ```go Go
  package main

  import (
  	"context"
  	"fmt"
  	"log"
  	"os"

  	"github.com/anthropics/anthropic-sdk-go/v2"
  )

  func main() {
  	client := anthropic.NewClient()

  	key, err := os.ReadFile("service-account-key.json")
  	if err != nil {
  		log.Fatal(err)
  	}

  	credential, err := client.Beta.Organization.ClaudeTag.Bundles.Credentials.New(
  		context.Background(),
  		"capp_011CZkZjLP1cWxj5EtMmdgbq",
  		anthropic.BetaOrganizationClaudeTagBundleCredentialNewParams{
  			DisplayName:  "Cloud Storage reports",
  			AllowedHosts: []string{"storage.googleapis.com"},
  			Auth: anthropic.BetaClaudeTagBundleCredentialAuthParamUnion{
  				OfGCPServiceAccountKey: &anthropic.BetaClaudeTagBundleCredentialGCPServiceAccountKeyAuthParam{
  					Key:   string(key),
  					Scope: "https://www.googleapis.com/auth/devstorage.read_only",
  				},
  			},
  		},
  	)
  	if err != nil {
  		log.Fatal(err)
  	}

  	fmt.Println(credential.ID)
  }
  ```

  ```java Java
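  import com.anthropic.client.AnthropicClient;
  import com.anthropic.client.okhttp.AnthropicOkHttpClient;
  import com.anthropic.models.beta.organization.claudetag.bundles.credentials.BetaClaudeTagBundleCredentialGcpServiceAccountKeyAuthParam;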
  import com.anthropic.models.beta.organization.claudetag.bundles.credentials.CredentialCreateParams;

  void main() throws IOException {
      AnthropicClient client = AnthropicOkHttpClient.fromEnv();

      var auth = BetaClaudeTagBundleCredentialGcpServiceAccountKeyAuthParam.builder()
          .key(Files.readString(Path.of("service-account-key.json")))
          .scope("https://www.googleapis.com/auth/devstorage.read_only")
          .build();
      var params = CredentialCreateParams.builder()
          .displayName("Cloud Storage reports")
          .addAllowedHost("storage.googleapis.com")
          .auth(auth)
          .build();
      var credential = client.beta().organization().claudeTag().bundles().credentials()
          .create("capp_011CZkZjLP1cWxj5EtMmdgbq", params);

      IO.println(credential.id());
  }
  ```

  ```php PHP
  <?php

  require 'vendor/autoload.php';

  use Anthropic\Client;

  $client = new Client();

  $key = file_get_contents('service-account-key.json')
      ?: throw new \RuntimeException('Could not read the key file');

  $credential = $client->beta->organization->claudeTag->bundles->credentials->create(
      bundleID: 'capp_011CZkZjLP1cWxj5EtMmdgbq',
      displayName: 'Cloud Storage reports',
      allowedHosts: ['storage.googleapis.com'],
      auth: [
          'type' => 'gcp_service_account_key',
          'key' => $key,
          'scope' => 'https://www.googleapis.com/auth/devstorage.read_only',
      ],
  );

  echo "{$credential->id}\n";
  ```

  ```ruby Ruby
  require "anthropic"

  client = Anthropic::Client.new

  bundle_id = "capp_011CZkZjLP1cWxj5EtMmdgbq"
  credential = client.beta.organization.claude_tag.bundles.credentials.create(
    bundle_id,
    display_name: "Cloud Storage reports",
    allowed_hosts: ["storage.googleapis.com"],
    auth: {
      type: :gcp_service_account_key,
      key: File.read("service-account-key.json"),
      scope: "https://www.googleapis.com/auth/devstorage.read_only"
    }
  )

  puts credential.id
  ```

  ```rust Rust
  use anthropic::{
      Client,
      types::beta::organization::claude_tag::bundles::credentials::{
          BetaClaudeTagBundleCredentialGcpServiceAccountKeyAuthParam, CredentialCreateParams,
      },
  };

  #[tokio::main]
  async fn main() -> anthropic::Result<()> {
      // cargo add anthropic --features admin
      let client = Client::from_env()?;

      let key = tokio::fs::read_to_string("service-account-key.json").await?;
      let auth = BetaClaudeTagBundleCredentialGcpServiceAccountKeyAuthParam::builder()
          .key(key)
          .scope("https://www.googleapis.com/auth/devstorage.read_only")
          .build();
      let params = CredentialCreateParams::builder()
          .bundle_id("capp_011CZkZjLP1cWxj5EtMmdgbq")
          .display_name("Cloud Storage reports")
          .allowed_hosts(["storage.googleapis.com"])
          .auth(auth)
          .build();
      let credential = client
          .beta()
          .organization()
          .claude_tag()
          .bundles()
          .credentials()
          .create(params)
          .await?;

      println!("{}", credential.id);
      Ok(())
  }
  ```
</CodeGroup>

### `oauth2_jwt_bearer`

With an `oauth2_jwt_bearer` credential, Claude Tag signs a JSON Web Token (JWT) with RS256 and exchanges it for an access token, as [RFC 7523](https://www.rfc-editor.org/rfc/rfc7523) describes. Claude Tag then adds the access token to Claude’s request in the `Authorization` header.

| Field | Description |
| ----- | ----- |
| `private_key` (java, php: `privateKey`; csharp, go: `PrivateKey`) | Required, secret. An unencrypted RSA private key in PEM format. |
| `token_endpoint` (java, php: `tokenEndpoint`; csharp, go: `TokenEndpoint`) | Required. The HTTPS URL that exchanges the JWT for an access token. It can’t contain an IP address, username, query, or fragment. |
| `issuer` (csharp, go: `Issuer`) | Required. The JWT’s `iss` claim. |
| `audience` (csharp, go: `Audience`) | Required. The JWT’s `aud` claim. |
| `subject` (csharp, go: `Subject`) | Optional. The JWT’s `sub` claim. |
| `scope` (csharp, go: `Scope`) | Optional. The JWT’s `scope` claim. |
| `jwt_lifetime_seconds` (java, php: `jwtLifetimeSeconds`; csharp: `JwtLifetimeSeconds`; go: `JWTLifetimeSeconds`) | Optional. How long the JWT is valid, as an integer number of seconds. Defaults to 300. |
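
You could check the `token_endpoint` rule before you send a request. This sketch uses a hypothetical `valid_token_endpoint` function and covers only the conditions in the table, so the API might refuse URLs that it passes.

```python
import ipaddress
from urllib.parse import urlsplit


def valid_token_endpoint(url):
    """Hypothetical pre-check for the documented token_endpoint conditions."""
    parts = urlsplit(url)
    if parts.scheme != "https" or not parts.hostname:
        return False
    if parts.username is not None:
        return False
    if parts.query or parts.fragment:
        return False
    try:
        ipaddress.ip_address(parts.hostname)
    except ValueError:
        return True  # the host is a name, not an IP address
    return False


print(valid_token_endpoint("https://login.example.com/oauth2/token"))  # True
print(valid_token_endpoint("https://192.0.2.1/oauth2/token"))  # False
```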

These rules apply to the exchange:

* **Hosts:** `allowed_hosts` (java, php: `allowedHosts`; csharp, go: `AllowedHosts`) doesn’t need the token endpoint’s host, because Claude Tag sends that request, not Claude.
* **Scope:** Claude Tag sends `scope` (csharp, go: `Scope`) only in the JWT. If the service doesn’t read it there, the access token can have more or less access than you asked for.
* **Instance URL:** If the token response has an `instance_url`, as Salesforce’s does, the access token goes only to that URL’s host. List that host in `allowed_hosts` (java, php: `allowedHosts`; csharp, go: `AllowedHosts`), or no request gets the token.
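
To show where each field ends up, this sketch builds an RFC 7523 token request from an `auth` object. It isn’t Claude Tag’s code. The function names are hypothetical, and a placeholder stands in for the RS256 signer.

```python
import base64
import json
from urllib.parse import urlencode


def b64url(data):
    """Base64url without padding, as JWTs use."""
    return base64.urlsafe_b64encode(data).rstrip(b"=").decode("ascii")


def token_request_body(auth, now, sign):
    """Hypothetical helper: return the form body to POST to token_endpoint."""
    header = {"alg": "RS256"}
    claims = {
        "iss": auth["issuer"],
        "aud": auth["audience"],
        "exp": now + auth.get("jwt_lifetime_seconds", 300),
    }
    if "subject" in auth:
        claims["sub"] = auth["subject"]
    if "scope" in auth:
        claims["scope"] = auth["scope"]  # in the JWT only, not in the form body

    signing_input = ".".join(
        b64url(json.dumps(part).encode("utf-8")) for part in (header, claims)
    )
    signature = sign(signing_input.encode("ascii"))
    return urlencode(
        {
            "grant_type": "urn:ietf:params:oauth:grant-type:jwt-bearer",
            "assertion": f"{signing_input}.{b64url(signature)}",
        }
    )


auth = {
    "issuer": "crm-client",
    "audience": "https://login.example.com",
    "scope": "read",  # made-up scope
}
# Placeholder signer: a real one returns an RS256 signature made with private_key
form = token_request_body(auth, now=1_800_000_000, sign=lambda data: b"placeholder")
print(form)
```

RFC 7523 lists `sub` as a required claim, so a service might refuse a JWT that has no `subject`.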

This request adds a JWT bearer credential with the key from the file `private-key.pem`:

<CodeGroup>
  ```bash cURL
  # Requires jq, which turns the key file into a JSON string
  curl -X POST "https://api.anthropic.com/v1/organizations/claude_tag/bundles/capp_011CZkZjLP1cWxj5EtMmdgbq/credentials" \
    -H "content-type: application/json" \
    -H "x-api-key: $ANTHROPIC_API_KEY" \
    -H "anthropic-version: 2026-10-21" \
    -H "anthropic-beta: experimental-claude-tag-2026-10-21" \
    -d @- <<EOF
  {
    "display_name": "Customer records",
    "allowed_hosts": ["crm.example.com"],
    "auth": {
      "type": "oauth2_jwt_bearer",
      "private_key": $(jq -Rs . private-key.pem),
      "token_endpoint": "https://login.example.com/oauth2/token",
      "issuer": "crm-client",
      "audience": "https://login.example.com"
    }
  }
  EOF
  ```

  ```bash CLI
  ant beta:organization:claude-tag:bundles:credentials create \
    --bundle-id capp_011CZkZjLP1cWxj5EtMmdgbq <<'YAML'
  display_name: Customer records
  allowed_hosts: [crm.example.com]
  auth:
    type: oauth2_jwt_bearer
    private_key: "@./private-key.pem"
    token_endpoint: https://login.example.com/oauth2/token
    issuer: crm-client
    audience: https://login.example.com
  YAML
  ```

  ```python Python
  from pathlib import Path

  import anthropic

  client = anthropic.Anthropic()

  credential = client.beta.organization.claude_tag.bundles.credentials.create(
      "capp_011CZkZjLP1cWxj5EtMmdgbq",
      display_name="Customer records",
      allowed_hosts=["crm.example.com"],
      auth={
          "type": "oauth2_jwt_bearer",
          "private_key": Path("private-key.pem").read_text(),
          "token_endpoint": "https://login.example.com/oauth2/token",
          "issuer": "crm-client",
          "audience": "https://login.example.com",
      },
  )

  print(credential.id)
  ```

  ```typescript TypeScript
  import { readFile } from "node:fs/promises";
  import Anthropic from "@anthropic-ai/sdk";

  const client = new Anthropic();

  const credential = await client.beta.organization.claudeTag.bundles.credentials.create(
    "capp_011CZkZjLP1cWxj5EtMmdgbq",
    {
      display_name: "Customer records",
      allowed_hosts: ["crm.example.com"],
      auth: {
        type: "oauth2_jwt_bearer",
        private_key: await readFile("private-key.pem", "utf8"),
        token_endpoint: "https://login.example.com/oauth2/token",
        issuer: "crm-client",
        audience: "https://login.example.com"
      }
    }
  );

  console.log(credential.id);
  ```

  ```csharp C#
  using Anthropic;
  using Anthropic.Models.Beta.Organization.ClaudeTag.Bundles.Credentials;

  AnthropicClient client = new();

  var credential = await client.Beta.Organization.ClaudeTag.Bundles.Credentials.Create(
      "capp_011CZkZjLP1cWxj5EtMmdgbq",
      new()
      {
          DisplayName = "Customer records",
          AllowedHosts = ["crm.example.com"],
          Auth = new BetaClaudeTagBundleCredentialOAuth2JwtBearerAuthParam
          {
              PrivateKey = await File.ReadAllTextAsync("private-key.pem"),
              TokenEndpoint = "https://login.example.com/oauth2/token",
              Issuer = "crm-client",
              Audience = "https://login.example.com",
          },
      }
  );

  Console.WriteLine(credential.ID);
  ```

  ```go Go
  package main

  import (
  	"context"
  	"fmt"
  	"log"
  	"os"

  	"github.com/anthropics/anthropic-sdk-go/v2"
  )

  func main() {
  	client := anthropic.NewClient()

  	privateKey, err := os.ReadFile("private-key.pem")
  	if err != nil {
  		log.Fatal(err)
  	}

  	credential, err := client.Beta.Organization.ClaudeTag.Bundles.Credentials.New(
  		context.Background(),
  		"capp_011CZkZjLP1cWxj5EtMmdgbq",
  		anthropic.BetaOrganizationClaudeTagBundleCredentialNewParams{
  			DisplayName:  "Customer records",
  			AllowedHosts: []string{"crm.example.com"},
  			Auth: anthropic.BetaClaudeTagBundleCredentialAuthParamUnion{
  				OfOAuth2JWTBearer: &anthropic.BetaClaudeTagBundleCredentialOAuth2JWTBearerAuthParam{
  					PrivateKey:    string(privateKey),
  					TokenEndpoint: "https://login.example.com/oauth2/token",
  					Issuer:        "crm-client",
  					Audience:      "https://login.example.com",
  				},
  			},
  		},
  	)
  	if err != nil {
  		log.Fatal(err)
  	}

  	fmt.Println(credential.ID)
  }
  ```

  ```java Java
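  import com.anthropic.client.AnthropicClient;
  import com.anthropic.client.okhttp.AnthropicOkHttpClient;
  import com.anthropic.models.beta.organization.claudetag.bundles.credentials.BetaClaudeTagBundleCredentialOAuth2JwtBearerAuthParam;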
  import com.anthropic.models.beta.organization.claudetag.bundles.credentials.CredentialCreateParams;

  void main() throws IOException {
      AnthropicClient client = AnthropicOkHttpClient.fromEnv();

      var auth = BetaClaudeTagBundleCredentialOAuth2JwtBearerAuthParam.builder()
          .privateKey(Files.readString(Path.of("private-key.pem")))
          .tokenEndpoint("https://login.example.com/oauth2/token")
          .issuer("crm-client")
          .audience("https://login.example.com")
          .build();
      var params = CredentialCreateParams.builder()
          .displayName("Customer records")
          .addAllowedHost("crm.example.com")
          .auth(auth)
          .build();
      var credential = client.beta().organization().claudeTag().bundles().credentials()
          .create("capp_011CZkZjLP1cWxj5EtMmdgbq", params);

      IO.println(credential.id());
  }
  ```

  ```php PHP
  <?php

  require 'vendor/autoload.php';

  use Anthropic\Client;

  $client = new Client();

  $privateKey = file_get_contents('private-key.pem')
      ?: throw new \RuntimeException('Could not read the key file');

  $credential = $client->beta->organization->claudeTag->bundles->credentials->create(
      bundleID: 'capp_011CZkZjLP1cWxj5EtMmdgbq',
      displayName: 'Customer records',
      allowedHosts: ['crm.example.com'],
      auth: [
          'type' => 'oauth2_jwt_bearer',
          'privateKey' => $privateKey,
          'tokenEndpoint' => 'https://login.example.com/oauth2/token',
          'issuer' => 'crm-client',
          'audience' => 'https://login.example.com',
      ],
  );

  echo "{$credential->id}\n";
  ```

  ```ruby Ruby
  require "anthropic"

  client = Anthropic::Client.new

  bundle_id = "capp_011CZkZjLP1cWxj5EtMmdgbq"
  credential = client.beta.organization.claude_tag.bundles.credentials.create(
    bundle_id,
    display_name: "Customer records",
    allowed_hosts: ["crm.example.com"],
    auth: {
      type: :oauth2_jwt_bearer,
      private_key: File.read("private-key.pem"),
      token_endpoint: "https://login.example.com/oauth2/token",
      issuer: "crm-client",
      audience: "https://login.example.com"
    }
  )

  puts credential.id
  ```

  ```rust Rust
  use anthropic::{
      Client,
      types::beta::organization::claude_tag::bundles::credentials::{
          BetaClaudeTagBundleCredentialOAuth2JwtBearerAuthParam, CredentialCreateParams,
      },
  };

  #[tokio::main]
  async fn main() -> anthropic::Result<()> {
      // cargo add anthropic --features admin
      let client = Client::from_env()?;

      let private_key = tokio::fs::read_to_string("private-key.pem").await?;
      let auth = BetaClaudeTagBundleCredentialOAuth2JwtBearerAuthParam::builder()
          .private_key(private_key)
          .token_endpoint("https://login.example.com/oauth2/token")
          .issuer("crm-client")
          .audience("https://login.example.com")
          .build();
      let params = CredentialCreateParams::builder()
          .bundle_id("capp_011CZkZjLP1cWxj5EtMmdgbq")
          .display_name("Customer records")
          .allowed_hosts(["crm.example.com"])
          .auth(auth)
          .build();
      let credential = client
          .beta()
          .organization()
          .claude_tag()
          .bundles()
          .credentials()
          .create(params)
          .await?;

      println!("{}", credential.id);
      Ok(())
  }
  ```
</CodeGroup>

## Credential hosts and paths

A credential that you add applies when Claude’s request matches both its hosts and its path prefixes. The request must use HTTPS on port 443 and can use any method.

| Field | Example entry | What it matches |
| ----- | ----- | ----- |
| `allowed_hosts` | `api.example.com` | That host only |
| `allowed_hosts` | `*.example.com` | Every host under `example.com` at any depth, but not `example.com` itself |
| `path_prefixes` | `/v1/data` | Every path that starts with that text, including `/v1/data-2` |
| `path_prefixes` | `/v1/data/` | Paths under `/v1/data/`, but not `/v1/data` itself |

An empty `path_prefixes` (java, php: `pathPrefixes`; csharp, go: `PathPrefixes`) list matches every path. Sending JSON `null` stores an empty list.
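
The matching rules can be sketched as a small function. The names `host_matches` and `credential_applies` are hypothetical. The sketch assumes lowercase host entries and compares paths as plain text, because this page doesn’t say how paths are normalized.

```python
from urllib.parse import urlsplit


def host_matches(entry, host):
    """Hypothetical model of one allowed_hosts entry (assumes lowercase entries)."""
    if entry.startswith("*."):
        # Keeping the leading dot excludes the parent domain itself
        return host.endswith(entry[1:])
    return host == entry


def credential_applies(credential, url):
    """Hypothetical model: the request must match a host and a path prefix."""
    parts = urlsplit(url)
    if parts.scheme != "https" or parts.port not in (None, 443):
        return False
    host = parts.hostname or ""
    if not any(host_matches(entry, host) for entry in credential["allowed_hosts"]):
        return False
    prefixes = credential["path_prefixes"]
    # An empty list matches every path; assumption: no path normalization
    return not prefixes or any(parts.path.startswith(p) for p in prefixes)


credential = {"allowed_hosts": ["*.example.com"], "path_prefixes": ["/v1/data/"]}
print(credential_applies(credential, "https://a.b.example.com/v1/data/1"))  # True
print(credential_applies(credential, "https://example.com/v1/data/1"))  # False
print(credential_applies(credential, "https://api.example.com/v1/data"))  # False
```

End a prefix with `/` if you don’t want it to match sibling paths such as `/v1/data-2`.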

The API refuses these entries:

* An IP address, a name with no dot, a host with a scheme or port, or `*` alone
* A `*.` entry that covers hosts of unrelated owners, such as `*.com` or `*.github.io`
* A host that no credential can reach, such as one of Anthropic’s own
* A host or wildcard that overlaps a [block entry](https://platform.claude.com/docs/en/manage-claude/claude-tag-api/domains#block) for port 443 in any of your Bundles, even for only some methods or paths
* A path prefix that is `/` alone or doesn’t start with `/`
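
Some of these refusals depend only on the entry’s text, so a client could catch them early. This sketch uses hypothetical function names and is only a partial check. It can’t detect entries such as `*.github.io`, unreachable hosts, or overlaps with block entries.

```python
import ipaddress


def host_problem(entry):
    """Hypothetical pre-check: return why a host entry is refused, or None."""
    if entry == "*":
        return "bare wildcard"
    try:
        ipaddress.ip_address(entry.strip("[]"))
    except ValueError:
        pass  # not an IP address, so keep checking
    else:
        return "IP address"
    if ":" in entry:
        return "scheme or port"
    # Removing "*." first also catches wildcards such as *.com
    if "." not in entry.removeprefix("*."):
        return "no dot"
    return None


def prefix_problem(prefix):
    """Hypothetical pre-check: return why a path prefix is refused, or None."""
    if prefix == "/":
        return "slash alone"
    if not prefix.startswith("/"):
        return "no leading slash"
    return None


for entry in ["api.example.com", "api.example.com:8443", "localhost", "*.com"]:
    print(entry, host_problem(entry))
```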

Path prefixes don’t replace the service’s own permissions, so also limit what the secret can access at the service.

Credentials don’t apply to [requests that domain entries don’t cover](https://platform.claude.com/docs/en/manage-claude/claude-tag-api/domain-rules#not-covered), even though the API accepts their hosts. In an [environment that Anthropic hosts](https://claude.com/docs/claude-tag/concepts/glossary#environment), these include requests to GitHub and from Claude’s fetch tool.

### Overlapping credentials

Adding or updating a credential returns `409` if it would create one of these overlaps within a Bundle:

* The credential has exactly the same hosts and path prefixes, in any order, as another that isn’t read-only.
* The credential covers a host that a read-only credential covers, whatever their paths.

The API accepts other overlaps, with these results for Claude’s requests:

* **Several credentials match:** Claude Tag sends the one that comes first in the [order of precedence](https://platform.claude.com/docs/en/manage-claude/claude-tag-api/domain-rules#order). If they’re at the same level, you can’t choose which one Claude Tag sends.
* **A credential and an [allow entry](https://platform.claude.com/docs/en/manage-claude/claude-tag-api/domains#allow) match:** The [request can lose its credential](https://platform.claude.com/docs/en/manage-claude/claude-tag-api/domain-rules#allow-side-effects) in some channels, so don’t add an allow entry for the same requests.
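
To anticipate a `409`, you could compare a new or updated credential with the Bundle’s existing ones. This sketch is one reading of the two refused overlaps. The function names and sample credentials are hypothetical, and the wildcard comparison is an assumption based on the host matching table.

```python
def hosts_overlap(a, b):
    """Hypothetical check: can one host match both allowed_hosts entries?"""
    a_wild, b_wild = a.startswith("*."), b.startswith("*.")
    if a_wild and b_wild:
        # Assumption: two wildcards overlap when one domain is under the other
        return a[1:].endswith(b[1:]) or b[1:].endswith(a[1:])
    if a_wild:
        return b.endswith(a[1:])
    if b_wild:
        return a.endswith(b[1:])
    return a == b


def find_conflict(candidate, existing):
    """Hypothetical check: return the ID of a conflicting credential, or None."""
    hosts = set(candidate["allowed_hosts"])
    prefixes = set(candidate.get("path_prefixes") or [])
    for other in existing:
        if other["id"] == candidate.get("id"):
            continue  # an update doesn't conflict with itself
        if other["read_only"]:
            # Any shared host conflicts, whatever the paths
            if any(hosts_overlap(a, b) for a in hosts for b in other["allowed_hosts"]):
                return other["id"]
        elif (
            set(other["allowed_hosts"]) == hosts
            and set(other["path_prefixes"]) == prefixes
        ):
            return other["id"]
    return None


# Made-up credentials with only the fields that the check reads
existing = [
    {
        "id": "apc_A",
        "read_only": True,
        "allowed_hosts": ["*.example.com"],
        "path_prefixes": None,
    },
    {
        "id": "apc_B",
        "read_only": False,
        "allowed_hosts": ["api.example.org"],
        "path_prefixes": ["/v1/"],
    },
]
print(find_conflict({"allowed_hosts": ["crm.example.com"]}, existing))  # apc_A
print(find_conflict({"allowed_hosts": ["api.example.org"]}, existing))  # None
```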

## Credential updates

An update keeps each field that you leave out. Fields that you send have these results:

| Field | Result |
| ----- | ----- |
| `display_name` | Replaces the name |
| `allowed_hosts`, `path_prefixes` | Replaces the whole list |
| `auth` for `bearer` or `basic` | Replaces the whole object |
| `auth` for `gcp_service_account_key` or `oauth2_jwt_bearer` | Changes only the fields that you send in it, and `null` resets an optional field |

If you send `auth` (csharp, go: `Auth`), it must include the credential’s current `type`, which can’t change. To use another type, delete the credential and add a new one.
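
This sketch models how an update combines with the stored credential. The `apply_update` function and the sample values are hypothetical, and it doesn’t check whether the update needs the secret.

```python
import copy


def apply_update(stored, update):
    """Hypothetical model of the update table. Fields left out keep their values."""
    result = copy.deepcopy(stored)
    for field in ("display_name", "allowed_hosts"):
        if field in update:
            result[field] = update[field]
    if "path_prefixes" in update:
        result["path_prefixes"] = update["path_prefixes"] or []  # null stores []

    if "auth" in update:
        auth = update["auth"]
        if auth.get("type") != stored["auth"]["type"]:
            raise ValueError("auth must include the credential's current type")
        if auth["type"] in ("bearer", "basic"):
            result["auth"] = copy.deepcopy(auth)  # replaces the whole object
        else:
            for name, value in auth.items():
                if value is None and name == "jwt_lifetime_seconds":
                    result["auth"][name] = 300  # null resets it to 300
                elif value is None:
                    # A null optional subject or scope means none is used
                    result["auth"].pop(name, None)
                else:
                    result["auth"][name] = value
    return result


stored = {
    "display_name": "Cloud Storage reports",
    "allowed_hosts": ["storage.googleapis.com"],
    "path_prefixes": [],
    "auth": {
        "type": "gcp_service_account_key",
        "key": "OLD_KEY",
        "scope": "https://www.googleapis.com/auth/devstorage.read_only",
        "subject": "reports@example.com",
    },
}
update = {"auth": {"type": "gcp_service_account_key", "key": "NEW_KEY", "subject": None}}
updated = apply_update(stored, update)
print(sorted(updated["auth"]))  # ['key', 'scope', 'type']
```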

An update that does either of the following must send the secret, or it returns `400` with `credential_auth_required`:

* Lets the credential match requests that it didn’t match before, such as by adding or replacing a host
* Changes a setting in `auth` (csharp, go: `Auth`), such as `scope` (csharp, go: `Scope`) or `token_endpoint` (java, php: `tokenEndpoint`; csharp, go: `TokenEndpoint`)

The secret that you send replaces the stored one:

| Type | Secret to send in `auth` |
| ----- | ----- |
| `bearer` | `headers` with every header and its value |
| `basic` | `username` and `password` |
| `gcp_service_account_key` | `key` |
| `oauth2_jwt_bearer` | `private_key` |
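
A client could estimate in advance whether an update must carry the secret. This sketch is an interpretation of the two conditions, with hypothetical function names. It assumes that an entry already covered by a stored entry doesn’t count as matching new requests.

```python
SECRET_FIELDS = {
    "bearer": {"headers"},
    "basic": {"username", "password"},
    "gcp_service_account_key": {"key"},
    "oauth2_jwt_bearer": {"private_key"},
}


def host_covered(new, old):
    """Hypothetical check: does the old entry match every host the new one does?"""
    if old.startswith("*."):
        return new.endswith(old[1:])
    return new == old


def needs_secret(stored, update):
    """Hypothetical estimate of when credential_auth_required applies."""
    # Assumption: narrowing hosts or paths doesn't require the secret
    old_hosts = stored["allowed_hosts"]
    for host in update.get("allowed_hosts", []):
        if not any(host_covered(host, old) for old in old_hosts):
            return True

    old_prefixes = stored["path_prefixes"]
    if old_prefixes and "path_prefixes" in update:
        new_prefixes = update["path_prefixes"] or []
        if not new_prefixes:
            return True  # an empty list widens the match to every path
        if not all(p.startswith(tuple(old_prefixes)) for p in new_prefixes):
            return True

    # Any changed auth field that isn't the type or the secret is a setting
    skipped = SECRET_FIELDS[stored["auth"]["type"]] | {"type"}
    return any(
        stored["auth"].get(name) != value
        for name, value in update.get("auth", {}).items()
        if name not in skipped
    )


# Made-up stored credential, as a response returns it (no private_key)
stored = {
    "allowed_hosts": ["crm.example.com"],
    "path_prefixes": ["/v1/"],
    "auth": {"type": "oauth2_jwt_bearer", "issuer": "crm-client"},
}
print(needs_secret(stored, {"display_name": "CRM"}))  # False
print(needs_secret(stored, {"allowed_hosts": ["crm2.example.com"]}))  # True
```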

## Read-only credentials

The API can read a credential whose `read_only` (java, php: `readOnly`; csharp, go: `ReadOnly`) is `true`, but an update or delete returns `400` with `credential_read_only`. To change or delete it, use claude.ai. Read-only describes what this API can change, not what Claude can do with the credential.

A credential is read-only in these cases:

* Its `auth.type` isn’t one of the four [credential types](https://platform.claude.com/docs/en/manage-claude/claude-tag-api/credential-rules#types) that the API can add. Examples are `aws_sigv4` and `oauth2_authorization_code`.
* It has a setting that this API doesn’t have, such as a limit on HTTP methods, another port, or extra JWT claims.
* Claude can’t use it because it’s waiting for approval or isn’t enabled in claude.ai.

A change in claude.ai can make a credential that you added read-only. The API then can’t rotate its secret.

The API doesn’t show which paths a read-only credential matches. Its `path_prefixes` (java, php: `pathPrefixes`; csharp, go: `PathPrefixes`) is always `null` (python, rust: `None`; ruby, go: `nil`; java: `Optional.empty()`), so check its paths in claude.ai.
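
A script that rotates secrets might check `read_only` first instead of waiting for the `400`. In this sketch, `plan_rotation` and the sample credentials are hypothetical.

```python
def plan_rotation(credentials):
    """Hypothetical helper: split IDs by where the secret can be changed."""
    through_api, in_claude_ai = [], []
    for credential in credentials:
        # Check the flag, not auth.type: a supported type can also be read-only
        target = in_claude_ai if credential["read_only"] else through_api
        target.append(credential["id"])
    return through_api, in_claude_ai


# Made-up sample data
sample = [
    {"id": "apc_A", "read_only": False, "auth": {"type": "bearer"}},
    {"id": "apc_B", "read_only": True, "auth": {"type": "aws_sigv4"}},
    {"id": "apc_C", "read_only": True, "auth": {"type": "bearer"}},
]
print(plan_rotation(sample))  # (['apc_A'], ['apc_B', 'apc_C'])
```

Read the flag again on each run, because a change in claude.ai can turn it on.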

## Credential limits

You can add credentials until a Bundle holds 100, including any that people added. After that, adding one returns `400` with `credential_limit_exceeded`.

A request outside any of these limits returns `400` with no error code:

| Field | Limit |
| ----- | ----- |
| `display_name` | Up to 255 characters |
| `allowed_hosts` | 1–100 entries |
| `path_prefixes` | Up to 8 entries of up to 128 bytes each |
| `headers` | 1–16 entries |
| A header’s `name` | Up to 128 bytes |
| A header’s `value` | Up to 8,192 bytes |
| `username` | 1–512 bytes |
| `password` | Up to 8,192 bytes |
| `key`, `private_key` | Up to 65,536 bytes |
| `jwt_lifetime_seconds` | 1–3,600 seconds |
| `token_endpoint`, `issuer`, `audience`, `subject`, `scope` | Up to 4,096 bytes each |
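
Because these errors have no error code, a local check can help you find the field at fault. This sketch covers a request that adds a credential. The `over_limit` function is hypothetical.

```python
# (minimum, maximum) size in bytes for the string fields in auth
AUTH_BYTES = {
    "username": (1, 512),
    "password": (0, 8192),
    "key": (0, 65536),
    "private_key": (0, 65536),
    "token_endpoint": (0, 4096),
    "issuer": (0, 4096),
    "audience": (0, 4096),
    "subject": (0, 4096),
    "scope": (0, 4096),
}


def size(text):
    """Length in UTF-8 bytes."""
    return len(text.encode("utf-8"))


def over_limit(body):
    """Hypothetical pre-check: return the fields that are outside a limit."""
    auth = body["auth"]
    prefixes = body.get("path_prefixes") or []
    problems = []

    if len(body["display_name"]) > 255:  # characters, not bytes
        problems.append("display_name")
    if not 1 <= len(body["allowed_hosts"]) <= 100:
        problems.append("allowed_hosts")
    if len(prefixes) > 8 or any(size(p) > 128 for p in prefixes):
        problems.append("path_prefixes")

    if "headers" in auth:
        headers = auth["headers"]
        if not 1 <= len(headers) <= 16 or any(
            size(h["name"]) > 128 or size(h["value"]) > 8192 for h in headers
        ):
            problems.append("headers")
    for field, (low, high) in AUTH_BYTES.items():
        if field in auth and not low <= size(auth[field]) <= high:
            problems.append(field)
    if not 1 <= auth.get("jwt_lifetime_seconds", 300) <= 3600:
        problems.append("jwt_lifetime_seconds")
    return problems


# "é" is one character but two UTF-8 bytes (sample values are made up)
body = {
    "display_name": "é" * 200,
    "allowed_hosts": ["api.example.com"],
    "path_prefixes": ["/" + "é" * 100],
    "auth": {"type": "basic", "username": "YOUR_API_KEY", "password": ""},
}
print(over_limit(body))  # ['path_prefixes']
```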