---
title: Claude Tag domain fields and rules
url: https://platform.claude.com/docs/en/manage-claude/claude-tag-api/domain-rules
description: Endpoints and fields for a Bundle's domain entries, with the order of precedence and the requests that entries don't cover.
featureMetadata:
  status: beta
  betaHeader: experimental-claude-tag-2026-10-21
---

> **Beta:** The Claude Tag API is available to Claude Enterprise organizations only.

These fields and rules apply when you [manage a Claude Tag Bundle’s domains](https://platform.claude.com/docs/en/manage-claude/claude-tag-api/domains). For each error code and its fix, use [Claude Tag API troubleshooting](https://platform.claude.com/docs/en/manage-claude/claude-tag-api/troubleshooting#domain-errors).

## Domain endpoints

Each URL starts with `https://api.anthropic.com/v1/organizations/claude_tag/bundles/{bundle_id}`. Send an [Enterprise Admin API key](https://platform.claude.com/docs/en/manage-claude/claude-tag-api/rules-and-limits#scopes) and the [Claude Tag API headers](https://platform.claude.com/docs/en/manage-claude/claude-tag-api/rules-and-limits#clients-and-headers).

| Request | What it does |
| ----- | ----- |
| `POST /domains` | Adds a domain entry and returns it |
| `GET /domains` | Returns the Bundle’s domain entries as a [paginated list](https://platform.claude.com/docs/en/manage-claude/claude-tag-api/rules-and-limits#pagination) |
| `GET /domains/{domain_id}` | Returns one domain entry |
| `POST /domains/{domain_id}` | Updates a domain entry and returns it |
| `DELETE /domains/{domain_id}` | Deletes a domain entry and returns its ID in `bundle_domain_id` (java: `bundleDomainId`; php: `bundleDomainID`; csharp, go: `BundleDomainID`) |
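
The following minimal sketch shows how the base URL, the paths in this table, and the headers fit together. It builds requests without sending them. `domain_request` is a hypothetical helper, and the header values and IDs are copied from the cURL sample on this page.

```python
import json
import os
from urllib.request import Request

BASE = "https://api.anthropic.com/v1/organizations/claude_tag/bundles"


def domain_request(method, bundle_id, domain_id=None, body=None):
    """Hypothetical helper: build, but don't send, a domain endpoint request."""
    url = f"{BASE}/{bundle_id}/domains"
    if domain_id is not None:
        url += f"/{domain_id}"
    headers = {
        "x-api-key": os.environ.get("ANTHROPIC_API_KEY", ""),
        "anthropic-version": "2026-10-21",
        "anthropic-beta": "experimental-claude-tag-2026-10-21",
    }
    data = None
    if body is not None:
        # Only adds and updates carry a JSON body.
        headers["content-type"] = "application/json"
        data = json.dumps(body).encode()
    return Request(url, data=data, headers=headers, method=method)


bundle_id = "capp_011CZkZjLP1cWxj5EtMmdgbq"
domain_id = "apr_01Tk7mWb4XcQ9dF2yLs8Vn3e"

list_request = domain_request("GET", bundle_id)
delete_request = domain_request("DELETE", bundle_id, domain_id)
print(list_request.get_method(), list_request.full_url)
print(delete_request.get_method(), delete_request.full_url)
```

Adds and updates both use `POST`. The `domain_id` in the path is what makes a request an update.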

## Domain entry fields

The API reference and error messages call a domain entry a Bundle Domain. A request that adds one takes these fields:

| Field | Type | Description |
| ----- | ----- | ----- |
| `match` (csharp, go: `Match`; rust: `request_match`) | Object | Required. The [match fields](https://platform.claude.com/docs/en/manage-claude/claude-tag-api/domain-rules#match), which select requests. |
| `action` (csharp, go: `Action`) | Object | Required. `{"type": "allow"}` for an allow entry or `{"type": "block"}` for a block entry. |
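
As a minimal sketch, these are the smallest request bodies that include both required fields. The host names are placeholders.

```python
import json

# Placeholder hosts. Only "hosts" is required inside "match".
allow_body = {"match": {"hosts": ["api.example.com"]}, "action": {"type": "allow"}}
block_body = {"match": {"hosts": ["ads.example.com"]}, "action": {"type": "block"}}

print(json.dumps(allow_body))
print(json.dumps(block_body))
```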

A domain entry in a response includes the same two fields, plus these:

| Field | Type | Description |
| ----- | ----- | ----- |
| `type` (csharp, go: `Type`; java: `_type()`) | String | Always `bundle_domain`. |
| `id` (csharp, go: `ID`) | String | The entry’s ID, which starts with `apr_`. |
| `bundle_id` (java: `bundleId`; php: `bundleID`; csharp, go: `BundleID`) | String | The Bundle’s ID. |
| `match.condition` (csharp, go: `Match.Condition`; rust: `request_match.condition`) | String | An extra condition on the request in Common Expression Language (CEL). It’s `null` (python, rust: `None`; ruby: `nil`; java: `Optional.empty()`; go: `""`) if there is none. The API can’t set it. |
| `read_only` (java, php: `readOnly`; csharp, go: `ReadOnly`) | Boolean | `true` for a [read-only entry](https://platform.claude.com/docs/en/manage-claude/claude-tag-api/domain-rules#read-only). |
| `created_at` (java, php: `createdAt`; csharp, go: `CreatedAt`), `updated_at` (java, php: `updatedAt`; csharp, go: `UpdatedAt`) | RFC 3339 timestamp | When the entry was added and last changed. |
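
The following sketch parses an entry shaped like these tables. The JSON is an illustration, not a captured response: the host and timestamps are invented, and it assumes that "every path" reads back as `null`.

```python
import json
from datetime import datetime

# Illustrative entry: the host and timestamps are invented, and
# "path_patterns": null for "every path" is an assumption.
raw = """{
  "type": "bundle_domain",
  "id": "apr_01Tk7mWb4XcQ9dF2yLs8Vn3e",
  "bundle_id": "capp_011CZkZjLP1cWxj5EtMmdgbq",
  "match": {
    "hosts": ["api.example.com"],
    "ports": [443],
    "methods": ["GET", "HEAD", "OPTIONS"],
    "path_patterns": null,
    "condition": null
  },
  "action": {"type": "allow"},
  "read_only": false,
  "created_at": "2026-11-02T09:30:00Z",
  "updated_at": "2026-11-03T14:00:00Z"
}"""


def parse_timestamp(value):
    """Hypothetical helper. Python before 3.11 doesn't accept a trailing Z."""
    return datetime.fromisoformat(value.replace("Z", "+00:00"))


entry = json.loads(raw)
has_condition = entry["match"]["condition"] is not None
was_changed = parse_timestamp(entry["updated_at"]) > parse_timestamp(entry["created_at"])

print(has_condition, was_changed)  # False True
```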

## Match fields

The fields that you can send in `match` (csharp, go: `Match`; rust: `request_match`) are lists. A domain entry matches a request that fits at least one item in every list. When you add an entry, a field that you leave out gets its default:

| Field | What it lists | Default for allow | Default for block |
| ----- | ----- | ----- | ----- |
| `hosts` (csharp, go: `Hosts`) | [Hosts](https://platform.claude.com/docs/en/manage-claude/claude-tag-api/domain-rules#hosts) | Required | Required |
| `ports` (csharp, go: `Ports`) | Port numbers from 1 to 65,535 | `443` | Every port |
| `methods` (csharp, go: `Methods`; ruby: `http_methods`) | [HTTP methods](https://platform.claude.com/docs/en/manage-claude/claude-tag-api/domain-rules#methods) | `GET`, `HEAD`, `OPTIONS` | Every method |
| `path_patterns` (java, php: `pathPatterns`; csharp, go: `PathPatterns`) | [Path patterns](https://platform.claude.com/docs/en/manage-claude/claude-tag-api/domain-rules#path-patterns) | Every path | Every path |

To match every method or path, send `null` for that field. To make a block entry match every port, set `ports` (csharp, go: `Ports`) to `null`. An allow entry’s ports must be a list. [Domain entry updates](https://platform.claude.com/docs/en/manage-claude/claude-tag-api/domain-rules#updates) has a sample.
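
The following sketch models these defaults and the "one item in every list" rule locally. `resolve_match` and `matches` are hypothetical helpers, not part of the API. To stay short, the sketch compares hosts by exact name and uses Python’s `re` module in place of RE2.

```python
import re

# None stands for "every value", like null in a request.
DEFAULTS = {
    "allow": {"ports": [443], "methods": ["GET", "HEAD", "OPTIONS"], "path_patterns": None},
    "block": {"ports": None, "methods": None, "path_patterns": None},
}


def resolve_match(action, match):
    """Hypothetical helper: fill in the fields that a new entry leaves out."""
    if not match.get("hosts"):
        raise ValueError("hosts is required")
    resolved = {**DEFAULTS[action], **match}
    if action == "allow" and resolved["ports"] is None:
        raise ValueError("an allow entry's ports must be a list")
    return resolved


def matches(match, host, port, method, path):
    """Hypothetical helper: the request must fit one item in every list."""
    patterns = match["path_patterns"]
    return (
        host in match["hosts"]  # Simplification: exact names only, no wildcards.
        and (match["ports"] is None or port in match["ports"])
        and (match["methods"] is None or method in match["methods"])
        and (patterns is None or any(re.search(p, path) for p in patterns))
    )


allow = resolve_match("allow", {"hosts": ["api.example.com"]})
block = resolve_match("block", {"hosts": ["api.example.com"]})

print(matches(allow, "api.example.com", 443, "POST", "/v1"))   # False
print(matches(block, "api.example.com", 8443, "POST", "/v1"))  # True
```

The same `match` object therefore selects fewer requests in an allow entry than in a block entry.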

In an [environment that Anthropic hosts](https://claude.com/docs/claude-tag/concepts/glossary#environment), an allow entry can’t give Claude access to any of the following:

* HTTPS on a port other than 443
* A non-HTTP protocol, such as SSH
* A private network address

### Hosts

A host can’t have a scheme, port, or path. Write it in one of these forms:

| Form | What it matches |
| ----- | ----- |
| `example.com` | That host only |
| `*.example.com` | Every host under `example.com` at any depth, but not `example.com` itself |
| `*` | Every host |

You can use `*` only in an allow entry that has no other host. Before you do, read [Allow all hosts](https://claude.com/docs/claude-tag/admins/add-connections#allow-all-hosts) in the Claude Tag documentation.

The API refuses a name with no dot, such as `localhost`, and a wildcard over a top-level domain, such as `*.com`.
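
As a minimal sketch, the host rules in this section could be checked before you send a request. `check_hosts` and `host_matches` are hypothetical helpers. They assume lowercase names and cover only the rules listed here, so the API might refuse other values too.

```python
def check_hosts(action, hosts):
    """Hypothetical helper: raise ValueError for hosts this section rules out."""
    for host in hosts:
        if host == "*":
            if action != "allow" or len(hosts) != 1:
                raise ValueError("* must be the only host in an allow entry")
            continue
        if ":" in host or "/" in host:
            raise ValueError(f"{host}: remove the scheme, port, or path")
        name = host[2:] if host.startswith("*.") else host
        # Catches both "localhost" and "*.com".
        if "." not in name:
            raise ValueError(f"{host}: needs a name with a dot")


def host_matches(pattern, host):
    """Hypothetical helper. Assumes that both values are lowercase."""
    if pattern == "*":
        return True
    if pattern.startswith("*."):
        # Keeping the leading dot excludes example.com and notexample.com.
        return host.endswith(pattern[1:])
    return host == pattern


check_hosts("block", ["example.com", "*.example.com"])
print(host_matches("*.example.com", "a.b.example.com"))  # True
print(host_matches("*.example.com", "example.com"))      # False
```

To cover a domain and all of its subdomains, list both `example.com` and `*.example.com`.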

### HTTP methods

`methods` (csharp, go: `Methods`; ruby: `http_methods`) takes `GET`, `HEAD`, `POST`, `PUT`, `PATCH`, `DELETE`, and `OPTIONS`.

A block entry blocks only the methods that it lists. One that lists all seven still doesn’t block another method, such as `PROPFIND`. To block every method, set `methods` (csharp, go: `Methods`; ruby: `http_methods`) to `null`.

To let only some methods through, list them in an allow entry that names the host. Other methods still go through if a credential or another allow entry matches them.
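
This short sketch shows why listing all seven methods differs from sending `null`. `blocks_method` is a hypothetical helper that looks only at the method.

```python
ALL_SEVEN = ["GET", "HEAD", "POST", "PUT", "PATCH", "DELETE", "OPTIONS"]


def blocks_method(methods, method):
    """Hypothetical helper: None (null in a request) matches every method."""
    return methods is None or method in methods


print(blocks_method(ALL_SEVEN, "PROPFIND"))  # False: not in the list
print(blocks_method(None, "PROPFIND"))       # True
```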

### Path patterns

Each path pattern is an [RE2 regular expression](https://github.com/google/re2/wiki/Syntax), compared with the request’s decoded path without its query string.

A pattern can match anywhere in the path, so start it with `^` to match from the beginning:

| Pattern | What it matches |
| ----- | ----- |
| `/docs` | `/docs`, `/docs-old`, and `/private/docs/plan` |
| `^/docs/` | Paths under `/docs/`, but not `/docs` itself |
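
You can try patterns locally with a sketch like this one. It uses Python’s `re` module in place of RE2. Simple patterns like these behave the same in both, but `re` also accepts syntax that RE2 doesn’t, such as backreferences and lookarounds. `path_matches` is a hypothetical helper.

```python
import re
from urllib.parse import unquote, urlsplit


def path_matches(pattern, url):
    """Hypothetical helper: test a pattern against a URL's decoded path."""
    # urlsplit drops the query string, and unquote decodes the path.
    path = unquote(urlsplit(url).path)
    # search, unlike match, finds the pattern anywhere in the path.
    return re.search(pattern, path) is not None


print(path_matches("/docs", "https://example.com/private/docs/plan"))  # True
print(path_matches("^/docs/", "https://example.com/docs"))             # False
print(path_matches("^/docs/", "https://example.com/%64ocs/intro"))     # True: %64 is "d"
print(path_matches("/docs", "https://example.com/home?next=/docs"))    # False
```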

## Order of precedence

In an environment that Anthropic hosts, [Agent Proxy](https://claude.com/docs/claude-tag/concepts/glossary#agent-proxy) checks these levels in order. It stops at the first level that has a domain entry or a [Bundle credential](https://platform.claude.com/docs/en/manage-claude/claude-tag-api/credentials) that matches the request:

1. Bundles attached to the Slack channel, including by a rule in claude.ai that applies a Bundle in many channels.
2. Bundles attached to the channel’s workspace.
3. Bundles attached to your Slack defaults, which cover every workspace.
4. Bundles attached more widely, such as to your organization.

The result depends on what matches at that level:

* **A block entry:** The request is refused, even if an allow entry or a credential at the same level also matches.
* **Only an allow entry or a credential:** The request goes through.

If nothing matches the request at any level, the result depends on its host:

* **A host that an allow entry limits to some methods or paths:** The request is refused. The entry can be at any of the four levels. An entry for `*`, or one limited only by port, doesn’t count.
* **Any other host:** The request goes through only if the environment’s network access setting allows it.

This order has these exceptions:

* A request that an allow entry lets through [usually still gets a matching credential](https://platform.claude.com/docs/en/manage-claude/claude-tag-api/domain-rules#allow-side-effects) from a wider level.
* [Read-only entries](https://platform.claude.com/docs/en/manage-claude/claude-tag-api/domain-rules#read-only) can have a priority that the API doesn’t show.
* A channel with [channel-only access](https://claude.com/docs/claude-tag/admins/restrict-access#how-channel-only-works) can’t use credentials from its workspace or a wider level.
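
The order of precedence can be sketched as a small decision function. This is a model for reasoning about your entries, not Agent Proxy’s implementation. `Rule` and `decide` are hypothetical. The sketch ignores ports, `*.` wildcards, and the exceptions listed here, and it uses Python’s `re` module in place of RE2.

```python
import re
from dataclasses import dataclass
from typing import List, Optional


@dataclass
class Rule:
    """Hypothetical model of a domain entry or a credential."""
    kind: str  # "allow", "block", or "credential"
    host: str  # An exact host name or "*"
    methods: Optional[List[str]] = None        # None matches every method
    path_patterns: Optional[List[str]] = None  # None matches every path

    def matches(self, host, method, path):
        patterns = self.path_patterns
        return (
            self.host in ("*", host)
            and (self.methods is None or method in self.methods)
            and (patterns is None or any(re.search(p, path) for p in patterns))
        )


def decide(levels, host, method, path, environment_allows):
    """levels: channel, workspace, Slack defaults, and wider rules, in order."""
    for rules in levels:
        hits = [r for r in rules if r.matches(host, method, path)]
        if hits:
            # The first level with a match decides, and a block wins there.
            return "refused" if any(r.kind == "block" for r in hits) else "allowed"
    # Nothing matched. An allow entry that limits this host by method or
    # path refuses the request. Entries for "*" don't count.
    limited = any(
        r.kind == "allow"
        and r.host == host
        and (r.methods is not None or r.path_patterns is not None)
        for rules in levels
        for r in rules
    )
    return "allowed" if environment_allows and not limited else "refused"


levels = [
    [Rule("allow", "api.example.com", methods=["GET"])],  # Channel
    [Rule("block", "api.example.com")],                   # Workspace
    [],                                                   # Slack defaults
    [],                                                   # Wider
]

print(decide(levels, "api.example.com", "GET", "/", False))   # allowed
print(decide(levels, "api.example.com", "POST", "/", True))   # refused
print(decide(levels, "docs.example.com", "GET", "/", True))   # allowed
```

The `GET` request never reaches the workspace’s block entry, because the channel level already matched it.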

### Keeping a host blocked everywhere

Suppose a workspace’s Bundle blocks `api.example.com`. A channel can still reach that host if a Bundle attached to the channel allows it. To find every exception, check the following:

* The allow entries of each Bundle, including entries for `*` and `*.example.com`
* The credentials of each Bundle
* Each [channel’s own Bundle](https://platform.claude.com/docs/en/manage-claude/claude-tag-api/bundle-rules-and-limits#claude-tag-managed) in claude.ai, because the API can’t read it
* Each channel’s environment, which controls some [requests that domain entries don’t cover](https://platform.claude.com/docs/en/manage-claude/claude-tag-api/domain-rules#not-covered)
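
The first check in this list can be scripted. This sketch assumes that you have already fetched every page of `GET /domains` for each Bundle. The IDs and the `allow_exceptions` helper are hypothetical, and the other three checks still need to be done separately.

```python
def covers(pattern, host):
    """Hypothetical helper: does a host pattern cover this host?"""
    if pattern == "*":
        return True
    if pattern.startswith("*."):
        return host.endswith(pattern[1:])
    return host == pattern


def allow_exceptions(bundles, host):
    """Hypothetical helper: list (Bundle ID, entry ID) pairs that allow the host."""
    return [
        (bundle_id, entry["id"])
        for bundle_id, entries in bundles.items()
        for entry in entries
        if entry["action"]["type"] == "allow"
        and any(covers(p, host) for p in entry["match"]["hosts"])
    ]


def entry(entry_id, action, *hosts):
    """Build a trimmed-down sample entry with invented IDs."""
    return {"id": entry_id, "action": {"type": action}, "match": {"hosts": list(hosts)}}


bundles = {
    "capp_workspace": [entry("apr_1", "block", "api.example.com")],
    "capp_channel": [entry("apr_2", "allow", "*.example.com")],
    "capp_org": [entry("apr_3", "allow", "*"), entry("apr_4", "allow", "example.org")],
}

found = allow_exceptions(bundles, "api.example.com")
print(found)  # [('capp_channel', 'apr_2'), ('capp_org', 'apr_3')]
```

Not every result is an exception: an allow entry overrides the block entry if its Bundle is attached at an earlier level in the order of precedence, but read-only entries can have a priority that the API doesn’t show.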

### When an allow entry takes access away

An allow entry can have these effects on requests that already work:

* **Requests that only the environment allowed can be refused:** By default, an allow entry limits its hosts to `GET`, `HEAD`, and `OPTIONS`. A `POST` request to one of them is then refused, unless another allow entry or a credential matches it.
* **Requests can lose their credential:** A request that matches both an allow entry and a credential usually gets the credential. In some channels, such as those with channel-only access, the request can go out without the credential. Don’t add an allow entry for requests that a credential already matches.
* **Some tools can fail:** Agent Proxy decrypts requests to the entry’s hosts, which breaks client certificates and certificate pinning. For some Anthropic and GitHub hosts, such as `ghcr.io`, it also removes an `Authorization` header that Claude sets itself.
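
One way to catch the first effect is to compare a planned allow entry with the methods that a host needs. In this sketch, `methods_at_risk` is a hypothetical helper and the list of methods in use is an assumption that you would supply. It doesn’t account for other allow entries or credentials that might still match.

```python
DEFAULT_ALLOW_METHODS = ["GET", "HEAD", "OPTIONS"]


def methods_at_risk(match, methods_in_use):
    """Hypothetical helper: methods that a new allow entry wouldn't match."""
    # A missing field gets the default. None (null) allows every method.
    allowed = match.get("methods", DEFAULT_ALLOW_METHODS)
    if allowed is None:
        return []
    return [m for m in methods_in_use if m not in allowed]


in_use = ["GET", "POST"]  # Assumption: what Claude sends to this host today.

print(methods_at_risk({"hosts": ["api.example.com"]}, in_use))  # ['POST']
print(methods_at_risk({"hosts": ["api.example.com"], "methods": None}, in_use))  # []
```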

### Blocking part of a host

Block the whole host when you can. Blocking only some methods or paths has two drawbacks:

* **It’s less dependable:** The service might offer the same action through another method or path.
* **Some tools can fail:** Agent Proxy decrypts requests to the rest of the host, [as it does for an allow entry](https://platform.claude.com/docs/en/manage-claude/claude-tag-api/domain-rules#allow-side-effects).
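
This sketch illustrates the first drawback with an invented service that deletes a record through two different routes. The routes and the `blocks` helper are hypothetical, and Python’s `re` module stands in for RE2.

```python
import re


def blocks(match, method, path):
    """Hypothetical helper. Assumes that the host and port already match."""
    methods, patterns = match["methods"], match["path_patterns"]
    return (methods is None or method in methods) and (
        patterns is None or any(re.search(p, path) for p in patterns)
    )


partial = {"methods": ["DELETE"], "path_patterns": ["^/records/"]}
whole_host = {"methods": None, "path_patterns": None}

# Invented routes that perform the same action.
routes = [("DELETE", "/records/7"), ("POST", "/batch/delete")]

print([blocks(partial, m, p) for m, p in routes])     # [True, False]
print([blocks(whole_host, m, p) for m, p in routes])  # [True, True]
```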

## Requests that domain entries don’t cover

Domain entries apply only to requests that go through [Agent Proxy](https://claude.com/docs/claude-tag/concepts/glossary#agent-proxy). In an environment that Anthropic hosts, they don’t allow or block requests such as these:

| Request | What controls it |
| ----- | ----- |
| Pages that Claude opens with its fetch tool | The environment’s network access setting |
| Plain HTTP requests and some package installs | The environment’s network access setting |
| API requests and Git operations on GitHub | The [repositories that Claude can use](https://platform.claude.com/docs/en/manage-claude/claude-tag-bundle-repositories) |
| Web search | No network setting, because it runs on Anthropic’s servers |

To keep the fetch tool and plain HTTP requests from reaching a blocked host, you must also use an [environment that doesn’t allow the host](https://claude.com/docs/claude-tag/admins/add-connections#broad-web-access-through-the-environment).

### Self-hosted environments

In an environment that you host, domain entries apply only if its sessions send their requests through an Agent Proxy. For a proxy that you run, see [Self-hosted Agent Proxy](https://code.claude.com/docs/en/self-hosted-agent-proxy) in the Claude Code documentation.

## Domain entry updates

An update takes `match` (csharp, go: `Match`; rust: `request_match`), `action` (csharp, go: `Action`), or both, and follows these rules:

* **Fields that you leave out:** They keep their values, including fields inside `match` (csharp, go: `Match`; rust: `request_match`).
* **Lists that you send:** Each replaces the stored list.
* **Switching between allow and block:** Send `ports` (csharp, go: `Ports`), `methods` (csharp, go: `Methods`; ruby: `http_methods`), and `path_patterns` (java, php: `pathPatterns`; csharp, go: `PathPatterns`) in the same request as the new `action` (csharp, go: `Action`). Otherwise, the request returns `400` with no error code.
* **Sending back an entry that you read:** Send only `match` (csharp, go: `Match`; rust: `request_match`) and `action` (csharp, go: `Action`), and leave out `match.condition` (csharp, go: `Match.Condition`; rust: `request_match.condition`), which the API can’t set.

This request turns an allow entry into a block entry for every request to its hosts:

<CodeGroup>
  ```bash cURL
  curl -X POST "https://api.anthropic.com/v1/organizations/claude_tag/bundles/capp_011CZkZjLP1cWxj5EtMmdgbq/domains/apr_01Tk7mWb4XcQ9dF2yLs8Vn3e" \
    -H "content-type: application/json" \
    -H "x-api-key: $ANTHROPIC_API_KEY" \
    -H "anthropic-version: 2026-10-21" \
    -H "anthropic-beta: experimental-claude-tag-2026-10-21" \
    -d '{
      "match": {"ports": null, "methods": null, "path_patterns": null},
      "action": {"type": "block"}
    }'
  ```

  ```bash CLI
  ant beta:organization:claude-tag:bundles:domains update \
    --bundle-id capp_011CZkZjLP1cWxj5EtMmdgbq \
    --domain-id apr_01Tk7mWb4XcQ9dF2yLs8Vn3e \
    --match '{ports: null, methods: null, path_patterns: null}' \
    --action '{type: block}'
  ```

  ```python Python
  import anthropic

  client = anthropic.Anthropic()

  domain = client.beta.organization.claude_tag.bundles.domains.update(
      "apr_01Tk7mWb4XcQ9dF2yLs8Vn3e",
      bundle_id="capp_011CZkZjLP1cWxj5EtMmdgbq",
      # None matches every port, method, and path. The hosts stay the same.
      match={"ports": None, "methods": None, "path_patterns": None},
      action={"type": "block"},
  )

  print(domain.action.type)
  ```

  ```typescript TypeScript
  import Anthropic from "@anthropic-ai/sdk";

  const client = new Anthropic();

  const domain = await client.beta.organization.claudeTag.bundles.domains.update(
    "apr_01Tk7mWb4XcQ9dF2yLs8Vn3e",
    {
      bundle_id: "capp_011CZkZjLP1cWxj5EtMmdgbq",
      // null matches every port, method, and path. The hosts stay the same.
      match: { ports: null, methods: null, path_patterns: null },
      action: { type: "block" }
    }
  );

  console.log(domain.action.type);
  ```

  ```csharp C#
  using System;
  using Anthropic;
  using Anthropic.Models.Beta.Organization.ClaudeTag.Bundles.Domains;

  AnthropicClient client = new();

  var domain = await client.Beta.Organization.ClaudeTag.Bundles.Domains.Update(
      "apr_01Tk7mWb4XcQ9dF2yLs8Vn3e",
      new()
      {
          BundleID = "capp_011CZkZjLP1cWxj5EtMmdgbq",
          // null matches every port, method, and path. The hosts stay the same.
          Match = new()
          {
              Ports = null,
              Methods = null,
              PathPatterns = null,
          },
          Action = new BetaClaudeTagBundleDomainBlock(),
      }
  );

  Console.WriteLine(domain.Action.Type);
  ```

  ```go Go
  package main

  import (
  	"context"
  	"fmt"
  	"log"

  	"github.com/anthropics/anthropic-sdk-go/v2"
  	"github.com/anthropics/anthropic-sdk-go/v2/packages/param"
  )

  func main() {
  	client := anthropic.NewClient()

  	domain, err := client.Beta.Organization.ClaudeTag.Bundles.Domains.Update(
  		context.Background(),
  		"apr_01Tk7mWb4XcQ9dF2yLs8Vn3e",
  		anthropic.BetaOrganizationClaudeTagBundleDomainUpdateParams{
  			BundleID: "capp_011CZkZjLP1cWxj5EtMmdgbq",
  			// null matches every port, method, and path. The hosts stay the same.
  			Match: anthropic.BetaClaudeTagBundleDomainMatchUpdateParam{
  				Ports:        param.NullSlice[[]int64](),
  				Methods:      param.NullSlice[[]anthropic.BetaClaudeTagBundleDomainMethod](),
  				PathPatterns: param.NullSlice[[]string](),
  			},
  			Action: anthropic.BetaClaudeTagBundleDomainActionUnionParam{
  				OfBlock: &anthropic.BetaClaudeTagBundleDomainBlockParam{},
  			},
  		},
  	)
  	if err != nil {
  		log.Fatal(err)
  	}

  	fmt.Println(domain.Action.Type)
  }
  ```

  ```java Java
  import com.anthropic.client.AnthropicClient;
  import com.anthropic.client.okhttp.AnthropicOkHttpClient;
  import com.anthropic.models.beta.organization.claudetag.bundles.domains.BetaClaudeTagBundleDomainBlock;
  import com.anthropic.models.beta.organization.claudetag.bundles.domains.BetaClaudeTagBundleDomainMatchUpdate;
  import com.anthropic.models.beta.organization.claudetag.bundles.domains.DomainUpdateParams;
  import java.util.Optional;

  void main() {
      AnthropicClient client = AnthropicOkHttpClient.fromEnv();

      // Match every port, method, and path. The hosts stay the same.
      var match = BetaClaudeTagBundleDomainMatchUpdate.builder()
          .ports(Optional.empty())
          .methods(Optional.empty())
          .pathPatterns(Optional.empty())
          .build();
      var params = DomainUpdateParams.builder()
          .bundleId("capp_011CZkZjLP1cWxj5EtMmdgbq")
          .match(match)
          .action(BetaClaudeTagBundleDomainBlock.builder().build())
          .build();
      var domain = client.beta().organization().claudeTag().bundles().domains()
          .update("apr_01Tk7mWb4XcQ9dF2yLs8Vn3e", params);

      IO.println(domain.action().type());
  }
  ```

  ```php PHP
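  <?php

  require_once __DIR__ . '/vendor/autoload.php';

  use Anthropic\Client;

  $client = new Client();

  $domain = $client->beta->organization->claudeTag->bundles->domains->update(
      domainID: 'apr_01Tk7mWb4XcQ9dF2yLs8Vn3e',
      bundleID: 'capp_011CZkZjLP1cWxj5EtMmdgbq',
      // null matches every port, method, and path. The hosts stay the same.
      match: ['ports' => null, 'methods' => null, 'pathPatterns' => null],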
      action: ['type' => 'block'],
  );

  echo "{$domain->action->type}\n";
  ```

  ```ruby Ruby
  require "anthropic"

  client = Anthropic::Client.new

  bundle_id = "capp_011CZkZjLP1cWxj5EtMmdgbq"
  domain_id = "apr_01Tk7mWb4XcQ9dF2yLs8Vn3e"
  domain = client.beta.organization.claude_tag.bundles.domains.update(
    domain_id,
    bundle_id: bundle_id,
    # nil matches every port, method, and path. The hosts stay the same.
    match: { ports: nil, http_methods: nil, path_patterns: nil },
    action: { type: :block }
  )

  puts domain.action.type
  ```

  ```rust Rust
  use anthropic::{
      Client, Nullable,
      types::beta::organization::claude_tag::bundles::domains::{
          BetaClaudeTagBundleDomainAction, BetaClaudeTagBundleDomainMatchUpdate, DomainUpdateParams,
      },
  };

  #[tokio::main]
  async fn main() -> anthropic::Result<()> {
      // cargo add anthropic --features admin
      let client = Client::from_env()?;

      let every_request = BetaClaudeTagBundleDomainMatchUpdate::new()
          .ports(Nullable::Null)
          .methods(Nullable::Null)
          .path_patterns(Nullable::Null);
      let params = DomainUpdateParams::builder()
          .bundle_id("capp_011CZkZjLP1cWxj5EtMmdgbq")
          .domain_id("apr_01Tk7mWb4XcQ9dF2yLs8Vn3e")
          .request_match(every_request)
          .action(BetaClaudeTagBundleDomainAction::block())
          .build();
      let domain = client
          .beta()
          .organization()
          .claude_tag()
          .bundles()
          .domains()
          .update(params)
          .await?;

      println!("{}", domain.action.kind());
      Ok(())
  }
  ```
</CodeGroup>
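
To predict what an update will do, you can model the update rules locally. This is a minimal sketch: `writable_body` and `apply_update` are hypothetical helpers that work on plain dictionaries, and the stored entry is invented.

```python
import copy

SWITCH_FIELDS = ("ports", "methods", "path_patterns")


def writable_body(entry):
    """Hypothetical helper: keep only what you can send back."""
    match = {k: v for k, v in entry["match"].items() if k != "condition"}
    return {"match": match, "action": entry["action"]}


def apply_update(entry, body):
    """Hypothetical helper: return the entry as it should look after an update."""
    sent = body.get("match", {})
    action = body.get("action", entry["action"])
    if action["type"] != entry["action"]["type"]:
        missing = [f for f in SWITCH_FIELDS if f not in sent]
        if missing:
            # The API returns 400 in this case.
            raise ValueError(f"switching the action also needs {missing}")
    updated = copy.deepcopy(entry)
    # Sent fields replace stored ones. Omitted fields keep their values.
    updated["match"].update(sent)
    updated["action"] = action
    return updated


# Invented entry, trimmed to the fields that matter here.
stored = {
    "id": "apr_01Tk7mWb4XcQ9dF2yLs8Vn3e",
    "match": {
        "hosts": ["api.example.com"],
        "ports": [443],
        "methods": ["GET", "HEAD"],
        "path_patterns": None,
        "condition": None,
    },
    "action": {"type": "allow"},
}

updated = apply_update(stored, {"match": {"methods": ["POST"]}})
print(updated["match"]["methods"])  # ['POST']
print(updated["match"]["hosts"])    # ['api.example.com']
```

Because a list that you send replaces the stored list, include the existing items when you want to add one.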

## Read-only entries

The API can read a domain entry whose `read_only` (java, php: `readOnly`; csharp, go: `ReadOnly`) is `true`, but an update or delete returns `400` with [`domain_read_only`](https://platform.claude.com/docs/en/manage-claude/claude-tag-api/troubleshooting#domain-read-only). An entry is read-only if it has a setting that this API can’t set, such as these:

* A condition, which appears in `match.condition` (csharp, go: `Match.Condition`; rust: `request_match.condition`)
* Its own priority, which changes its place in the [order of precedence](https://platform.claude.com/docs/en/manage-claude/claude-tag-api/domain-rules#order)
* An approval requirement

An entry that requires approval appears as a block entry and refuses requests like one. No field tells it apart from other read-only block entries.

`read_only` (java, php: `readOnly`; csharp, go: `ReadOnly`) is unrelated to [Claude Tag read-only mode](https://platform.claude.com/docs/en/manage-claude/claude-tag-api/read-only-mode) and to the **Read-only** label in claude.ai. That label describes an entry’s allowed methods.
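
A script that updates or deletes entries can skip read-only ones to avoid `domain_read_only` errors. This sketch uses a hypothetical `split_entries` helper and invented entries.

```python
def split_entries(entries):
    """Hypothetical helper: separate editable entries from read-only ones."""
    editable = [e["id"] for e in entries if not e["read_only"]]
    read_only = [e["id"] for e in entries if e["read_only"]]
    return editable, read_only


# Invented entries, trimmed to the fields that matter here.
entries = [
    {"id": "apr_1", "action": {"type": "allow"}, "read_only": False},
    # This could require approval or have its own priority. No field says which.
    {"id": "apr_2", "action": {"type": "block"}, "read_only": True},
]

editable, read_only = split_entries(entries)
print(editable, read_only)  # ['apr_1'] ['apr_2']
```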

## Domain limits

You can add domain entries until a Bundle holds 500, including any that people added. A request to add another returns `400` with `domain_limit_exceeded`.

A request outside either of these limits returns `400` with no error code:

| Field | Limit |
| ----- | ----- |
| Each list in `match` | 1–100 items |
| Each path pattern | 1–1,024 bytes |
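
Because the list limit returns no error code, a local check can make a failure easier to trace. In this minimal sketch, `limit_problems` is a hypothetical helper that checks the entry count and the list sizes.

```python
MAX_ENTRIES = 500
MAX_ITEMS = 100


def limit_problems(match, existing_entries):
    """Hypothetical helper: list the entry and list limits that a new entry would break."""
    problems = []
    if existing_entries >= MAX_ENTRIES:
        problems.append("Bundle is full")
    for field, items in match.items():
        # None (null) isn't a list, so the item limit doesn't apply to it.
        if items is not None and not 1 <= len(items) <= MAX_ITEMS:
            problems.append(f"{field} needs 1 to {MAX_ITEMS} items")
    return problems


print(limit_problems({"hosts": ["example.com"], "methods": None}, 12))  # []
print(limit_problems({"hosts": ["example.com"], "methods": []}, 12))
# ['methods needs 1 to 100 items']
```

An empty list is outside the limit. To match every method or path, send `null` instead.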