---
title: Claude Tag read-only mode rules
url: https://platform.claude.com/docs/en/manage-claude/claude-tag-api/read-only-mode-rules
description: The manual changes that claude.ai and Slack refuse while read-only mode is on, and the ones that they allow.
featureMetadata:
  status: beta
  betaHeader: experimental-claude-tag-2026-10-21
---

> **Beta:** The Claude Tag API is available to Claude Enterprise organizations only.

These rules apply to changes that people make in claude.ai and Slack while [Claude Tag read-only mode](https://platform.claude.com/docs/en/manage-claude/claude-tag-api/read-only-mode) is on. A refused change is refused for everyone, including an organization owner.

An allowed change can overwrite what you set through the API, because the later change wins. While the mode is off, people can overwrite any setting or Bundle attachment.
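
A minimal sketch of the “later change wins” rule for a single setting. The `Change` record, its fields, the source labels, and `final_value` are hypothetical names, not part of the API. The sketch assumes that you already know whether a manual change is refused.

```python
from dataclasses import dataclass
from typing import Optional


@dataclass(frozen=True)
class Change:
    """Hypothetical record of one attempted change to a single setting."""

    source: str  # hypothetical labels: "api", "claude.ai", or "slack"
    value: str
    refused_in_read_only: bool = False


def final_value(changes: list[Change], read_only: bool) -> Optional[str]:
    """Replay changes, oldest first, and return the value that remains."""
    value = None
    for change in changes:
        # These rules apply to changes that people make in claude.ai and Slack.
        manual = change.source != "api"
        if read_only and manual and change.refused_in_read_only:
            continue  # a refused change leaves the earlier value in place
        value = change.value  # otherwise the later change wins
    return value


history = [
    Change("api", "from-api"),
    Change("slack", "from-slack", refused_in_read_only=True),
]
print(final_value(history, read_only=True))   # from-api
print(final_value(history, read_only=False))  # from-slack
```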

## Setting changes

The rules for [Claude Tag settings](https://platform.claude.com/docs/en/manage-claude/claude-tag-api/setting-values#settings) cover channels, group direct messages, workspaces, and the Slack defaults (Claude Tag’s **Slack** page in claude.ai).

| Setting | Result of a change |
| ----- | ----- |
| Whether Claude is on (`enabled`) | Refused |
| [Guest policy](https://platform.claude.com/docs/en/manage-claude/claude-tag-api/setting-values#guest-policy) (`guest_policy`) | Refused |
| `instructions` or `model` | Refused, unless made in Slack on a [group direct message](https://platform.claude.com/docs/en/manage-claude/claude-tag-api/channel-rules#group-direct-messages) |
| Environment (`environment_id`) | Refused, except to start or stop using a [self-hosted runner pool](https://platform.claude.com/docs/en/manage-claude/claude-tag-api/setting-values#accepted-values) |
| [Reply mode](https://platform.claude.com/docs/en/manage-claude/claude-tag-api/setting-values#reply-mode) (`reply_mode`) | Allowed |
| A Claude Tag setting that the API doesn’t manage | Allowed for an organization owner and for other people who can save it on a channel |
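
The table can be sketched as a local check, for example to predict which API-set values people can still overwrite. The setting names come from the table. The function and its keyword arguments are hypothetical, and the sketch assumes that any name not listed is a setting the API doesn’t manage.

```python
def setting_change_allowed(
    setting: str,
    *,
    in_slack: bool = False,             # hypothetical: change is made in Slack
    on_group_dm: bool = False,          # hypothetical: target is a group direct message
    toggles_runner_pool: bool = False,  # hypothetical: starts or stops using a pool
    is_owner: bool = False,             # hypothetical: organization owner
    can_save_on_channel: bool = False,  # hypothetical: can save it on a channel
) -> bool:
    """Return True if read-only mode lets this manual change through."""
    if setting in ("enabled", "guest_policy"):
        return False  # refused, even for an organization owner
    if setting in ("instructions", "model"):
        return in_slack and on_group_dm  # both conditions must hold
    if setting == "environment_id":
        return toggles_runner_pool
    if setting == "reply_mode":
        return True
    # Assumption: any other name is a setting that the API doesn't manage.
    return is_owner or can_save_on_channel


print(setting_change_allowed("enabled", is_owner=True))                  # False
print(setting_change_allowed("model", in_slack=True, on_group_dm=True))  # True
```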

## Channel changes

| Change | Result |
| ----- | ----- |
| Setting up a channel in claude.ai’s administrative settings | Refused |
| Removing a channel from Claude Tag | Refused, unless the channel has a [setting that stops the API from removing it](https://platform.claude.com/docs/en/manage-claude/claude-tag-api/channel-rules#cannot-remove) |
| Deleting a channel in Slack, which also removes it from Claude Tag | Allowed |
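
A minimal sketch of these three rules, showing that manual removal depends on whether the channel has a setting that stops the API from removing it. The function, the change labels, and `setting_stops_api_removal` are hypothetical names used only for illustration.

```python
def channel_change_allowed(change: str, setting_stops_api_removal: bool = False) -> bool:
    """Return True if read-only mode lets this manual change through.

    The change labels and setting_stops_api_removal are hypothetical, not API values.
    """
    if change == "set_up_in_admin_settings":
        return False
    if change == "remove_from_claude_tag":
        # Allowed only when a setting stops the API from removing the channel.
        return setting_stops_api_removal
    if change == "delete_in_slack":
        return True  # also removes the channel from Claude Tag
    raise ValueError(f"unknown change: {change}")


print(channel_change_allowed("remove_from_claude_tag"))                                  # False
print(channel_change_allowed("remove_from_claude_tag", setting_stops_api_removal=True))  # True
```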

### Actions that still set up a channel

These allowed actions can [set up a channel](https://platform.claude.com/docs/en/manage-claude/claude-tag-api/channel-rules#set-up-and-ownership) as a side effect, which makes the channel appear in the API’s list of channels:

* Using Claude in the channel for the first time
* Saving an allowed setting on the channel
* Adding Claude to the channel in Slack, unless Claude is off there

Slack Connect channels (channels shared with another organization) are an exception: adding Claude can set one up even where Claude is off. That happens if Claude can’t confirm that the person who added it is a full member of your organization. The channel then stores the guest policy `restrict`.
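
One reading of what adding Claude in Slack can do, as a sketch that includes the Slack Connect exception. The function and its arguments are hypothetical. `None` stands for “this page doesn’t name a stored guest policy” and is not an API value.

```python
from typing import Optional


def result_of_adding_claude(
    claude_is_off: bool,          # hypothetical: Claude is off in the channel
    slack_connect: bool,          # hypothetical: shared with another organization
    full_member_confirmed: bool,  # hypothetical: Claude confirmed a full member added it
) -> tuple[bool, Optional[str]]:
    """Return (can set up the channel, guest policy that the channel stores)."""
    if slack_connect and not full_member_confirmed:
        return True, "restrict"  # the Slack Connect exception, even where Claude is off
    if not claude_is_off:
        return True, None  # None means no policy is named for this case
    return False, None


print(result_of_adding_claude(True, True, False))   # (True, 'restrict')
print(result_of_adding_claude(True, False, False))  # (False, None)
```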

## Workspace changes

These rules cover Slack workspaces and [Enterprise Grids](https://platform.claude.com/docs/en/manage-claude/claude-tag-api/channel-rules#enterprise-grid).

| Change | Result |
| ----- | ----- |
| Making a new connection to a workspace or Grid | Allowed for an organization owner |
| Manually adding a workspace from a connected Grid | Refused |
| Using Claude in a Grid workspace for the first time, which sets it up automatically | Allowed |
| Disconnecting a workspace or Grid in claude.ai | Refused |
| Uninstalling Claude’s Slack app, which can disconnect a workspace and [delete the workspace’s data](https://claude.com/docs/claude-tag/concepts/data-lifecycle#actions-in-slack) | Allowed |
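
A minimal sketch of the workspace rules as a lookup, which shows that the person’s role matters for only one of them. The change labels, `WORKSPACE_RULES`, and the function are hypothetical names, not API values.

```python
# Hypothetical labels, one per row of the workspace table.
WORKSPACE_RULES = {
    "new_connection": "owner_only",
    "add_grid_workspace_manually": "refused",
    "first_use_in_grid_workspace": "allowed",
    "disconnect_in_claude_ai": "refused",
    "uninstall_slack_app": "allowed",
}


def workspace_change_allowed(change: str, is_owner: bool) -> bool:
    """Return True if read-only mode lets this manual change through."""
    rule = WORKSPACE_RULES[change]  # raises KeyError for an unknown label
    if rule == "owner_only":
        return is_owner
    return rule == "allowed"


print(workspace_change_allowed("new_connection", is_owner=True))           # True
print(workspace_change_allowed("disconnect_in_claude_ai", is_owner=True))  # False
```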

## Bundle changes

Read-only mode doesn’t fully lock the access that [Claude Tag Bundles](https://platform.claude.com/docs/en/manage-claude/claude-tag-api/bundles) give. Each allowed change in this section can affect what Claude can use in a channel.

### What a Bundle holds

People use claude.ai to change what a Bundle holds, including its instructions, repositories, plugins, credentials, and domains.

| Change | Result |
| ----- | ----- |
| Creating a Bundle or changing what it holds | Allowed for an organization owner or a [Claude Tag admin](https://claude.com/docs/claude-tag/concepts/glossary#claude-tag-admin). [Some other people can make limited changes](https://platform.claude.com/docs/en/manage-claude/claude-tag-api/bundle-rules-and-limits#who-can-change). |
| Changing what a [channel’s own Bundle](https://platform.claude.com/docs/en/manage-claude/claude-tag-api/bundle-rules-and-limits#claude-tag-managed) holds | Also allowed for people who can edit the channel |
| Turning a Bundle into the [on-call Bundle](https://platform.claude.com/docs/en/manage-claude/claude-tag-api/bundle-rules-and-limits#on-call-bundle) or back into a normal one | Refused |
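
These rules can be sketched as a check on the change and the person’s role. The function, change labels, role names, and return values are hypothetical. The sketch doesn’t model the limited changes that some other people can make, so it returns `"check_bundle_rules"` for those cases instead of guessing.

```python
def bundle_content_change(
    change: str,                     # hypothetical: "create", "edit", "toggle_on_call"
    role: str,                       # hypothetical: "owner", "tag_admin", "other"
    channels_own_bundle: bool = False,
    can_edit_channel: bool = False,
) -> str:
    """Return the result of a manual change while read-only mode is on."""
    if change == "toggle_on_call":
        return "refused"  # for every role
    if role in ("owner", "tag_admin"):
        return "allowed"
    if change == "edit" and channels_own_bundle and can_edit_channel:
        return "allowed"
    # Limited changes by other people aren't modeled in this sketch.
    return "check_bundle_rules"


print(bundle_content_change("toggle_on_call", "owner"))    # refused
print(bundle_content_change("edit", "other", True, True))  # allowed
```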

### Where a Bundle is attached

People can attach, detach, and delete the on-call Bundle and a channel’s own Bundle, wherever those Bundles are attached. The following rules apply to every other Bundle:

| Change | Result |
| ----- | ----- |
| Attaching or detaching the Bundle on a channel, group direct message, or workspace | Refused |
| Deleting the Bundle while it’s attached to a channel, group direct message, or workspace | Refused |
| Attaching or detaching the Bundle anywhere else, such as on the Slack defaults | Allowed |

Read-only mode doesn’t cover [channel rules](https://claude.com/docs/claude-tag/admins/attach-to-scope#attach-a-bundle-to-channels-by-name), which apply a Bundle in many channels at once. By setting one, a person can still give Claude a Bundle’s access in a channel.
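
A minimal sketch of the attachment rules. The functions, Bundle kinds, and place labels are hypothetical. The table doesn’t list deleting a Bundle that has no attachment to a channel, group direct message, or workspace, so the sketch returns `None` for that case.

```python
# Hypothetical labels for places and Bundle kinds.
LOCKED_PLACES = {"channel", "group_dm", "workspace"}
EXEMPT_KINDS = {"on_call", "channels_own"}


def can_attach_or_detach(kind: str, place: str) -> bool:
    """Exempt Bundles work anywhere; others only outside the locked places."""
    return kind in EXEMPT_KINDS or place not in LOCKED_PLACES


def can_delete(kind: str, attached_to: set[str]) -> bool | None:
    """A non-exempt Bundle can't be deleted while attached to a locked place."""
    if kind in EXEMPT_KINDS:
        return True
    if not LOCKED_PLACES.isdisjoint(attached_to):
        return False
    return None  # the table doesn't list this case


print(can_attach_or_detach("normal", "channel"))              # False
print(can_attach_or_detach("normal", "slack_defaults"))       # True
print(can_delete("normal", {"slack_defaults", "workspace"}))  # False
```

Channel rules sit outside these checks, so a `False` result doesn’t mean that the Bundle’s access can’t reach the channel.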

## Changes that the API can’t make either

Some refused changes aren’t available through the API, whether the mode is on or off. To make one, an organization owner must first [turn read-only mode off](https://platform.claude.com/docs/en/manage-claude/claude-tag-api/read-only-mode#turn-on). Examples include:

* Making a refused setting change on the Slack defaults
* Disconnecting a workspace or Grid
* Attaching a Bundle to a group direct message
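
The choice of how to make a change can be sketched as follows. The function, its arguments, and its return values are hypothetical, and preferring the manual route when it’s open is an assumption of the sketch.

```python
def route_for_change(read_only: bool, refused_manually: bool, api_supports: bool) -> str:
    """Pick a way to make a change. All names here are hypothetical."""
    if not read_only or not refused_manually:
        return "manual"  # assumption: prefer claude.ai or Slack when allowed
    if api_supports:
        return "api"
    # Refused by hand and unavailable through the API.
    return "owner_turns_mode_off_first"


# Disconnecting a workspace: refused by hand, and the API can't do it either.
print(route_for_change(True, True, False))  # owner_turns_mode_off_first
```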