---
title: Claude Tag setting values and inheritance
url: https://platform.claude.com/docs/en/manage-claude/claude-tag-api/setting-values
description: Each Claude Tag setting's values, name in claude.ai, rules for changes, inheritance, and sources.
featureMetadata:
  status: beta
  betaHeader: experimental-claude-tag-2026-10-21
---

> **Beta:** The Claude Tag API is available to Claude Enterprise organizations only.

## Settings

The [Claude Tag API](https://platform.claude.com/docs/en/manage-claude/claude-tag-api) has six settings. Each is optional in a request, and a response always holds all six.

For the request fields, see `update.settings` on `beta/organization/claude_tag/slack_channels/update` in [the API reference](https://platform.claude.com/docs/en/api/beta/organization/claude_tag/slack_channels/update#update.settings).

An organization owner changes the same settings in [Claude Tag settings](https://claude.ai/admin-settings/claude-tag), at **Organization settings > Claude Tag** in claude.ai. A channel’s page there uses these names:

| Setting | Name in claude.ai | Controls |
| ----- | ----- | ----- |
| `enabled` (csharp, go: `Enabled`) | **Enable Claude Tag in this channel** | Whether Claude is on |
| `instructions` (csharp, go: `Instructions`) | **Channel instructions** | Standing guidance that Claude reads in every session |
| `model` (csharp, go: `Model`) | **Model** | The default model for new and running sessions |
| `environment_id` (java: `environmentId`; php: `environmentID`; csharp, go: `EnvironmentID`) | **Environment** | Where sessions run |
| `guest_policy` (java, php: `guestPolicy`; csharp, go: `GuestPolicy`) | **How should Claude work in channels with guests** | What Claude does while a Slack guest is in the channel |
| `reply_mode` (java, php: `replyMode`; csharp, go: `ReplyMode`) | **How Claude participates** | How Claude takes part in the channel |

A [Bundle’s instructions](https://platform.claude.com/docs/en/manage-claude/claude-tag-api/bundles#instructions) (**Instructions** in claude.ai) are separate from these settings.

### Accepted values

| Setting | Accepts |
| ----- | ----- |
| `enabled` (csharp, go: `Enabled`) | A boolean |
| `instructions` (csharp, go: `Instructions`) | Text of at most 8,192 characters, after leading and trailing white space is trimmed |
| `model` (csharp, go: `Model`) | A [model ID](https://platform.claude.com/docs/en/models/overview) or a model line (such as `opus`) that your organization can use with Claude Tag, of at most 128 characters |
| `environment_id` (java: `environmentId`; php: `environmentID`; csharp, go: `EnvironmentID`) | The ID of an active environment (`env_`) or a self-hosted runner pool (`ccpool_`) |
| `guest_policy` (java, php: `guestPolicy`; csharp, go: `GuestPolicy`) | A [guest policy](https://platform.claude.com/docs/en/manage-claude/claude-tag-api/setting-values#guest-policy) object |
| `reply_mode` (java, php: `replyMode`; csharp, go: `ReplyMode`) | A [reply mode](https://platform.claude.com/docs/en/manage-claude/claude-tag-api/setting-values#reply-mode) object |

An environment or pool that your organization doesn’t have returns `404`, and an archived environment returns `400`. Separate rules apply to a [restricted pool](https://platform.claude.com/docs/en/manage-claude/claude-tag-api/setting-values#restricted-pools).

The API checks the model and the environment only when you write them. If either one changes later, such as when an environment is archived, responses keep returning the stored value.
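
A client can catch some shape errors before it sends a request. This is a minimal sketch of such a check, based on the accepted values table. The name `check_settings` is hypothetical.

```python
def check_settings(settings: dict) -> list[str]:
    """Hypothetical pre-check: return the names of settings with the wrong shape."""

    def is_typed_object(value) -> bool:
        # Guest policy and reply mode are objects such as {"type": "restrict"}.
        return isinstance(value, dict) and isinstance(value.get("type"), str)

    checks = {
        "enabled": lambda v: isinstance(v, bool),
        "instructions": lambda v: isinstance(v, str) and len(v.strip()) <= 8192,
        "model": lambda v: isinstance(v, str) and len(v) <= 128,
        "environment_id": lambda v: isinstance(v, str)
        and v.startswith(("env_", "ccpool_")),
        "guest_policy": is_typed_object,
        "reply_mode": is_typed_object,
    }
    return [
        name
        for name, value in settings.items()
        # Unknown names are flagged; None (JSON null) skips the shape check.
        if name not in checks or (value is not None and not checks[name](value))
    ]


print(check_settings({"enabled": True, "reply_mode": "automatic"}))  # ['reply_mode']
```

A check like this can’t tell whether your organization has a given model, environment, or pool. Only the API’s response shows that.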

### Rules for changes

[Update Slack Channel](https://platform.claude.com/docs/en/api/beta/organization/claude_tag/slack_channels/update) and [Update Slack Workspace](https://platform.claude.com/docs/en/api/beta/organization/claude_tag/slack_workspaces/update) require a `settings` (csharp, go: `Settings`) object, and [Set Up Slack Channel](https://platform.claude.com/docs/en/api/beta/organization/claude_tag/slack_channels/create) accepts one. These rules apply to it:

* **Left out:** The setting is unchanged.
* **Sent as `null`:** The API clears the setting, so the channel or workspace inherits it again. The [reply mode](https://platform.claude.com/docs/en/manage-claude/claude-tag-api/setting-values#reply-mode) and a [restricted pool](https://platform.claude.com/docs/en/manage-claude/claude-tag-api/setting-values#restricted-pools) have their own rules.
* **Blank instructions:** The API clears them.
* **Any value refused:** The API stores none of the settings in that request. A channel that the request set up stays set up.
* **Another change made while your request runs:** The API can return a [`409` conflict error](https://platform.claude.com/docs/en/manage-claude/claude-tag-api/troubleshooting#409), which usually means that it stored none of the request’s settings.

For fixes, see [Settings and channel errors](https://platform.claude.com/docs/en/manage-claude/claude-tag-api/troubleshooting#settings-errors) in Claude Tag API troubleshooting.
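
The difference between a setting that’s left out, one sent as `null`, and blank instructions can be sketched as a merge. The function `apply_settings` is hypothetical, models only those three rules, and skips the special cases for reply mode and restricted pools.

```python
import json


def apply_settings(stored: dict, sent: dict) -> dict:
    """Hypothetical model of an accepted update; not the API's implementation."""
    result = dict(stored)  # Settings left out of `sent` keep their stored value.
    for name, value in sent.items():
        if name == "instructions" and isinstance(value, str) and not value.strip():
            value = None  # Blank instructions are cleared.
        result[name] = value  # None (JSON null) clears, so the level inherits again.
    return result


stored = {"model": "opus", "instructions": "Be brief.", "enabled": False}
body = json.loads('{"settings": {"model": null, "instructions": "  "}}')
updated = apply_settings(stored, body["settings"])
print(updated)  # {'model': None, 'instructions': None, 'enabled': False}
```

Because `null` clears a setting, omit any key that you don’t mean to change instead of serializing it as `null`.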

## How each setting is inherited

Settings exist at these three levels, from nearest to broadest:

* The channel
* Its workspace
* Your organization’s Slack defaults, which an organization owner changes in claude.ai (mostly on the [**Slack** page](https://claude.ai/admin-settings/claude-tag/channels/slack)), not through the API

A [code channel](https://platform.claude.com/docs/en/manage-claude/claude-tag-api/setting-values#code-channels) or a [channel shared across an Enterprise Grid](https://platform.claude.com/docs/en/manage-claude/claude-tag-api/setting-values#grid-inheritance) can have one more level. The Claude Tag documentation calls a level a [Claude Tag scope](https://claude.com/docs/claude-tag/admins/customize).

Each setting is inherited on its own. For example, a channel can turn Claude on in a workspace that turns it off and still inherit the workspace’s model.

| Setting | Value that applies | If no level sets it |
| ----- | ----- | ----- |
| `enabled` | The nearest level’s | `true` |
| `instructions` | Every level’s text, joined broadest first with a blank line between | `null` |
| `model` | The nearest level’s | `null` (the product’s default model) |
| `environment_id` | The nearest level’s | `null` |
| `guest_policy` | The nearest level’s | `{"type": "restrict"}` |
| `reply_mode` | Only the channel’s own | `null` (see [When a channel stores no reply mode](https://platform.claude.com/docs/en/manage-claude/claude-tag-api/setting-values#no-reply-mode)) |
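
The table can be read as three rules: nearest level wins, instructions are joined, and reply mode isn’t inherited. This is a minimal sketch of those rules for a channel. The names `resolve` and `FALLBACKS` are hypothetical, and each level is assumed to be a dictionary of stored settings.

```python
# Settings that take the nearest level's value, with the value used if none sets it.
FALLBACKS = {
    "enabled": True,
    "model": None,
    "environment_id": None,
    "guest_policy": {"type": "restrict"},
}


def resolve(levels: list[dict]) -> dict:
    """Hypothetical resolver. `levels` is ordered nearest (the channel) first."""
    applied = {}
    for name, fallback in FALLBACKS.items():
        # Compare with None so that a stored False still counts as set.
        applied[name] = next(
            (level[name] for level in levels if level.get(name) is not None),
            fallback,
        )
    # Instructions: every level's text, broadest first, with a blank line between.
    texts = [lv["instructions"] for lv in reversed(levels) if lv.get("instructions")]
    applied["instructions"] = "\n\n".join(texts) or None
    # Reply mode: only the channel's own value.
    applied["reply_mode"] = levels[0].get("reply_mode")
    return applied


channel = {"enabled": True, "instructions": "Cite ticket numbers."}
workspace = {"enabled": False, "model": "opus"}
slack_defaults = {"instructions": "Be brief."}

applied = resolve([channel, workspace, slack_defaults])
print(applied["enabled"], applied["model"])  # True opus
```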

### Code channels

A code channel is a channel that was started from another channel, its parent. While the parent is a public channel in the same workspace, the parent is a level between the code channel and the workspace. That level contributes only the instructions and the environment.
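
One way to picture this is as a conditional, filtered level in the chain. In this sketch, `build_levels` and the `is_public` and `workspace` fields are hypothetical and aren’t fields of the API’s responses.

```python
PARENT_CONTRIBUTES = ("instructions", "environment_id")


def build_levels(channel, parent, workspace_settings, slack_defaults):
    """Hypothetical helper: list a code channel's levels, nearest first."""
    levels = [channel["settings"]]
    # `is_public` and `workspace` are hypothetical fields for this example.
    if parent["is_public"] and parent["workspace"] == channel["workspace"]:
        # Keep only the two settings that a parent can pass down.
        levels.append({k: parent["settings"].get(k) for k in PARENT_CONTRIBUTES})
    return levels + [workspace_settings, slack_defaults]


code_channel = {"workspace": "workspace-1", "settings": {}}
parent = {
    "workspace": "workspace-1",
    "is_public": True,
    "settings": {"model": "opus", "instructions": "Run the tests."},
}

levels = build_levels(code_channel, parent, {}, {})
print(levels[1])  # {'instructions': 'Run the tests.', 'environment_id': None}
```

The parent’s `model` is dropped, so the code channel takes its model from the workspace or the Slack defaults.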

### Channels shared across an Enterprise Grid

The same Slack channel can be set up under another workspace of its [Enterprise Grid](https://platform.claude.com/docs/en/manage-claude/claude-tag-api/channel-rules#enterprise-grid). If neither the channel nor its own workspace sets `enabled` (csharp, go: `Enabled`), a `true` stored for the channel under that other workspace overrides your Slack defaults. No other setting is inherited this way.

A read with inherited values returns that `true`. However, in [channels shared across workspaces](https://claude.com/docs/claude-tag/admins/restrict-access#channels-shared-across-workspaces-in-your-enterprise-grid), Claude might follow your Slack defaults alone, and no response shows when it does.
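
The order of precedence for `enabled` in such a read can be sketched as follows. The function and its parameters are hypothetical, `None` stands for a level that stores nothing, and the result models what the read returns, not necessarily what Claude does.

```python
def enabled_as_read(channel, workspace, other_grid_values, slack_default) -> bool:
    """Hypothetical model of `enabled` in a read with inherited values."""
    for value in (channel, workspace):
        if value is not None:
            return value
    # Only a stored True under another Grid workspace is inherited, never a False.
    if any(value is True for value in other_grid_values):
        return True
    # With no Slack default either, the built-in default is True.
    return slack_default if slack_default is not None else True


print(enabled_as_read(None, None, [True], False))   # True
print(enabled_as_read(None, False, [True], False))  # False
```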

## Stored and inherited values

Every `GET` request that returns channels or workspaces takes the `include_inherited` (java, php: `includeInherited`; csharp, go: `IncludeInherited`) query parameter. Its value determines what the JSON response holds in `settings`:

| Value | Response holds |
| ----- | ----- |
| `false` (default) | What the channel or workspace stores, with `null` for each setting that it doesn’t store |
| `true` | The [values that apply after inheritance](https://platform.claude.com/docs/en/manage-claude/claude-tag-api/audit#read-what-applies), so `enabled` and `guest_policy` are never `null` |

The response to a setup or an update always holds stored values. The parameter can cause these errors:

* **`400`:** Its value isn’t a boolean, or you sent it with a setup or an update.
* **`503`:** It’s `true` and the API can’t read a level. Send the request again.
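
A read of the values that apply can resend the request after a `503`. In this minimal sketch, `read_applied` and the `send_get` callable are hypothetical stand-ins for your HTTP client. The lowercase `true`, the attempt count, and the backoff are assumptions.

```python
import time
from urllib.parse import urlencode


def read_applied(send_get, url: str, attempts: int = 3, delay: float = 1.0):
    """Hypothetical helper. `send_get(url)` returns (status code, parsed body)."""
    # Assumption: the boolean is sent as the lowercase text "true".
    query = urlencode({"include_inherited": "true"})
    for attempt in range(attempts):
        status, body = send_get(f"{url}?{query}")
        # Retry only on 503; a 400 won't change if the same request is resent.
        if status != 503 or attempt == attempts - 1:
            return status, body
        time.sleep(delay * 2**attempt)  # Assumed exponential backoff.
    raise ValueError("attempts must be at least 1")


# A fake client with a placeholder URL: it fails once and then succeeds.
responses = iter([(503, None), (200, {"settings": {"enabled": True}})])
status, body = read_applied(lambda url: next(responses), "/placeholder", delay=0)
print(status)  # 200
```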

## Sources

A channel or workspace object always holds `sources` (csharp, go: `Sources`), which names the level that each setting’s value comes from. [Audit Claude Tag settings](https://platform.claude.com/docs/en/manage-claude/claude-tag-api/audit#read-what-applies) shows a full response.

For every setting except instructions, the source depends on the read:

| Read | Source of a setting that’s set | Source of one that isn’t |
| ----- | ----- | ----- |
| Stored values | The channel or workspace itself | `null` |
| What applies | The level that sets it | `{"type": "default"}` |
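
The same setting can therefore report a different source in each kind of read. This sketch shows the difference with a hypothetical `source_of` helper. The channel ID is a placeholder, and the Grid and code channel levels are left out.

```python
def source_of(name: str, levels: list, include_inherited: bool):
    """Hypothetical helper. `levels` holds (source, settings) pairs, nearest first."""
    # A stored read looks only at the object itself; reply mode is never inherited.
    own_only = not include_inherited or name == "reply_mode"
    for source, settings in levels[:1] if own_only else levels:
        if settings.get(name) is not None:
            return source
    return {"type": "default"} if include_inherited else None


levels = [
    ({"type": "slack_channel", "slack_channel_id": "placeholder"}, {}),
    ({"type": "slack_default"}, {"model": "opus"}),
]
print(source_of("model", levels, False))   # None
print(source_of("model", levels, True))    # {'type': 'slack_default'}
print(source_of("enabled", levels, True))  # {'type': 'default'}
```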

### Source types

A source is an object such as `{"type": "slack_workspace", "slack_workspace_id": "slws_011CZkZnWa7xPc3uJfZe5LgT"}`. Where a type has an ID field, that field is never `null`.

| `type` | Value comes from | ID field |
| ----- | ----- | ----- |
| `slack_channel` | The channel | `slack_channel_id` |
| `slack_workspace` | The workspace or [settings stored on its Grid](https://platform.claude.com/docs/en/manage-claude/claude-tag-api/channel-rules#grid-settings) | `slack_workspace_id` |
| `slack_parent_channel` | The parent of a [code channel](https://platform.claude.com/docs/en/manage-claude/claude-tag-api/setting-values#code-channels) | `slack_channel_id` |
| `slack_grid_channel` | The same channel [under another Grid workspace](https://platform.claude.com/docs/en/manage-claude/claude-tag-api/setting-values#grid-inheritance) | `slack`, with Slack’s own `workspace_id` and `channel_id` |
| `slack_default` | Your Slack defaults | None |
| `default` | The built-in default | None |

### Instruction sources

The source for instructions is a list of every level that contributes text, broadest first. The list is empty when no level contributes text. In a read of stored values, it can name only the channel or workspace itself.

The list shows whose text comes first, not where one level’s text ends. To get one level’s own text, read its stored values. For the Slack defaults, look in claude.ai.
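
Splitting the joined text on blank lines doesn’t recover each level’s text, because a level’s own text can contain a blank line. This sketch uses a hypothetical `join_instructions` helper, with sources shortened to their `type`, to show two different setups that read the same.

```python
def join_instructions(levels: list) -> tuple:
    """Hypothetical helper. `levels` holds (source type, text) pairs, broadest first."""
    contributing = [(source, text) for source, text in levels if text]
    joined = "\n\n".join(text for _, text in contributing) or None
    return joined, [source for source, _ in contributing]


first = join_instructions([
    ("slack_default", None),
    ("slack_workspace", "Be brief.\n\nCite tickets."),
    ("slack_channel", "Use English."),
])
second = join_instructions([
    ("slack_default", None),
    ("slack_workspace", "Be brief."),
    ("slack_channel", "Cite tickets.\n\nUse English."),
])
print(first == second)  # True
```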

## Guest policy

The guest policy applies to everyone in the channel while a Slack guest is in it.

| Value | Name in claude.ai | What Claude does |
| ----- | ----- | ----- |
| `{"type": "allow"}` | **Full access** | Answers |
| `{"type": "restrict"}` | **Restrict** | Doesn’t answer |
| `{"type": "channel_only"}` | **Channel only** | Answers with only the Bundles attached to the channel itself |

These rules apply:

* **A change on a channel:** It can end the channel’s running sessions, even when Set Up Slack Channel makes the change. The sessions end in the background, and the response doesn’t wait for them.
* **A change on a workspace:** It ends no session right away. In a channel that inherits the policy, a session can end when it next receives a message.
* **Availability:** If `channel_only` isn’t available to your organization, a request that sets it returns `400`.
* **Shared channels:** In channels shared through Slack Connect or across an Enterprise Grid, the policy’s [guest restrictions](https://claude.com/docs/claude-tag/admins/restrict-access#restrict-guest-channels) can apply even with no guest.
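
The three policies can be sketched as a choice of which Bundles Claude answers with. The function and its parameters are hypothetical. The sketch covers a channel that isn't shared through Slack Connect or across an Enterprise Grid. `other_bundles` holds the Bundles inherited from the workspace and from the **Slack** page, which apply under **Full access** or when no guest is in the channel.

```python
def bundles_in_use(policy, restrictions_apply, channel_bundles, other_bundles):
    """Hypothetical model: return the usable Bundles, or None if Claude doesn't answer."""
    # True while a guest is present.
    if not restrictions_apply or policy["type"] == "allow":
        return channel_bundles + other_bundles  # Inherited Bundles apply too.
    if policy["type"] == "channel_only":
        return list(channel_bundles)
    return None  # restrict: Claude doesn't answer.


print(bundles_in_use({"type": "channel_only"}, True, ["support"], ["finance"]))  # ['support']
print(bundles_in_use({"type": "restrict"}, True, ["support"], ["finance"]))      # None
```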

## Reply mode

The reply mode is an object such as `{"type": "mention_only"}`. [Control when Claude Tag responds](https://claude.com/docs/claude-tag/users/when-claude-responds) has the details of each mode.

| `type` | Name in claude.ai | What Claude does |
| ----- | ----- | ----- |
| `automatic` | **Respond automatically** | Reads the channel and replies when it can help, but can stop reading a quiet or busy channel on its own |
| `mention_only` | **Only when @-mentioned** | Replies when a person @-mentions it |
| `always_awake` | **Always awake** | Acts as under `automatic` but doesn’t stop reading the channel on its own |
| `thread` | **Start a thread session for every top-level message** | Starts a session in a thread under each new top-level message from a workspace member |

Two modes have exceptions:

* **`mention_only`:** Claude can reply with no mention in a thread that it’s already part of. In a [code channel](https://platform.claude.com/docs/en/manage-claude/claude-tag-api/setting-values#code-channels), it also replies to a person’s messages with no mention.
* **`thread`:** Some messages don’t start a session.
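
The `mention_only` exceptions can be sketched as a single condition. The function and its flags are hypothetical, and a `True` result means that Claude can reply, not that it always does.

```python
def can_reply_mention_only(
    from_person: bool,
    mentioned: bool,
    in_joined_thread: bool,
    is_code_channel: bool,
) -> bool:
    """Hypothetical model of when Claude can reply under `mention_only`."""
    if in_joined_thread:
        return True  # No mention is needed in a thread that Claude is part of.
    # Otherwise a person must mention Claude or write in a code channel.
    return from_person and (mentioned or is_code_channel)


print(can_reply_mention_only(True, False, False, False))  # False
print(can_reply_mention_only(True, False, False, True))   # True
```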

### Reply mode availability

The `always_awake` mode might not be available in a channel.

The `thread` mode might not be available to your organization, and it’s never available in these channels:

* A channel in which Claude hasn’t been used, even one that your request sets up
* A code channel
* A channel shared with another organization or across workspaces

Some channels can’t store any reply mode. These can include a [channel stored under a Grid’s ID](https://platform.claude.com/docs/en/manage-claude/claude-tag-api/channel-rules#grid-channels). Such channels keep the mode that people choose in Slack.
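
If you already know these facts about a channel, you can skip a `thread` request that would be refused. This is a minimal sketch. The function and its flags are hypothetical and aren’t fields of the API’s responses.

```python
def thread_blockers(claude_used: bool, is_code_channel: bool, is_shared: bool) -> list:
    """Hypothetical helper: list the reasons that rule out the `thread` mode."""
    reasons = []
    if not claude_used:
        reasons.append("Claude hasn't been used here")
    if is_code_channel:
        reasons.append("code channel")
    if is_shared:  # Shared with another organization or across workspaces.
        reasons.append("shared channel")
    return reasons


print(thread_blockers(True, True, False))  # ['code channel']
```

An empty list doesn’t guarantee success, because the mode might not be available to your organization.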

### How reply mode differs from other settings

Reply mode differs in three ways:

* **Only a channel stores it:** It’s always `null` in a workspace’s JSON.
* **You can’t clear it:** To restore Claude’s default behavior, store `automatic`.
* **People also change it:** A mode that a person chooses in Slack or claude.ai replaces the stored one, even in [Claude Tag read-only mode](https://platform.claude.com/docs/en/manage-claude/claude-tag-api/read-only-mode).

### When a channel stores no reply mode

A channel that stores no reply mode has `null` in its JSON, with the source `default` in a read of what applies. Claude’s behavior then depends on what people did:

* **A person chose a mode in Slack that isn’t stored, for example one chosen before the channel was set up:** That mode still applies, and a later read can return it in place of `null`.
* **A person attached the channel to an [on-call setup](https://claude.com/docs/claude-tag/admins/setup-oncall) before Claude’s first use:** It can start at `always_awake`, and that person can pick another mode.
* **Neither:** Claude uses `automatic`.
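
These cases can be sketched as a fallback chain. The function and its parameters are hypothetical, and the sketch assumes that a person’s choice takes priority over the on-call starting mode.

```python
def likely_mode(chosen_in_slack, starts_always_awake: bool) -> str:
    """Hypothetical model for a channel whose stored reply mode is null."""
    if chosen_in_slack is not None:
        return chosen_in_slack  # Assumption: a person's choice comes first.
    if starts_always_awake:
        # Possible when the channel joined an on-call setup before Claude's first use.
        return "always_awake"
    return "automatic"


print(likely_mode(None, False))           # automatic
print(likely_mode("mention_only", True))  # mention_only
```

A `null` reply mode therefore doesn’t always mean `automatic`. Store a mode if you need a read to name one.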

### What a reply mode request returns

| You send | To | Result |
| ----- | ----- | ----- |
| `null` | A workspace, or a channel that stores no reply mode | No change |
| `null` | A channel that stores a reply mode | `400` |
| A value other than `null` | A workspace, or a channel that can’t store a reply mode | `400` |
| A string, or an object with no `type` or an unknown `type` | A channel or workspace | `400` |
| `always_awake` or `thread` | A channel where that mode isn’t available | `400`, unless the channel already stores that mode |

If the refused request also set the channel up, its `error_code` is [`slack_channel_set_up_settings_refused`](https://platform.claude.com/docs/en/manage-claude/claude-tag-api/troubleshooting#slack-channel-set-up-settings-refused). Otherwise, the `400` response has no `error_code`.
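
The table’s rows can be sketched as one check. The function and its parameters are hypothetical, and a workspace is modeled as a target that stores no mode and can’t store one.

```python
MODES = ("automatic", "mention_only", "always_awake", "thread")


def reply_mode_refused(sent, stored, can_store: bool, unavailable=()) -> bool:
    """Hypothetical model: True if the request would return 400."""
    if sent is None:
        return stored is not None  # A stored mode can't be cleared.
    if not can_store:
        return True  # A workspace, or a channel that can't store a mode.
    if not isinstance(sent, dict) or sent.get("type") not in MODES:
        return True  # A string, a missing type, or an unknown type.
    # An unavailable mode is accepted only if the channel already stores it.
    already_stored = stored is not None and stored["type"] == sent["type"]
    return sent["type"] in unavailable and not already_stored


stored = {"type": "mention_only"}
print(reply_mode_refused(None, stored, True))                   # True
print(reply_mode_refused({"type": "automatic"}, stored, True))  # False
```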

## Restricted runner pools

A restricted pool is a self-hosted runner pool that only some members may use. An organization owner moves a channel or workspace onto or off one in claude.ai.

| Request | Result |
| ----- | ----- |
| Read a level that’s on a restricted pool | The pool’s `ccpool_` ID, as for any other pool |
| Resend that ID to the level that stores it | No change to the environment |
| Put a level on a pool that every member may use | Allowed |
| Put a level on a restricted pool | `400` with `runner_pool_restricted` |
| Change or clear the environment of a level on a restricted pool | `400` with `runner_pool_restricted` |

If a refused request also set the channel up, its `error_code` is `slack_channel_set_up_settings_refused` instead.
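
The write rules come down to whether the environment changes and whether either side of the change is a restricted pool. In this sketch, the function, the pool IDs, and the `restricted` set are hypothetical. It assumes that the request includes `environment_id`, and it ignores other errors, such as a missing or archived environment.

```python
def pool_error(sent, stored, restricted: set, sets_up_channel: bool = False):
    """Hypothetical model: return the expected error code, or None if allowed."""
    if sent == stored:
        return None  # Resending the stored ID doesn't change the environment.
    # Moving onto, moving off, or clearing (None) a restricted pool is refused.
    if stored in restricted or sent in restricted:
        if sets_up_channel:
            return "slack_channel_set_up_settings_refused"
        return "runner_pool_restricted"
    return None


restricted = {"ccpool_restricted_example"}  # Hypothetical ID.
print(pool_error(None, "ccpool_restricted_example", restricted))  # runner_pool_restricted
print(pool_error("ccpool_open_example", None, restricted))        # None
```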