---
title: Claude Tag Terraform rules
url: https://platform.claude.com/docs/en/manage-claude/claude-tag-api/terraform-rules
description: The Claude Tag resources and data sources in Terraform, and the rules for what an apply clears, keeps, and removes.
featureMetadata:
  status: beta
  betaHeader: experimental-claude-tag-2026-10-21
---

> **Beta:** The Claude Tag API is available to Claude Enterprise organizations only.

These rules apply when you [manage Claude Tag with Terraform](https://platform.claude.com/docs/en/manage-claude/claude-tag-api/terraform). The provider sends the beta header for you. The Claude Tag API’s [setting values](https://platform.claude.com/docs/en/manage-claude/claude-tag-api/setting-values), [rate limits](https://platform.claude.com/docs/en/manage-claude/claude-tag-api/rules-and-limits#rate-limits), and [error codes](https://platform.claude.com/docs/en/manage-claude/claude-tag-api/troubleshooting#errors) also apply.

## Provider configuration

The provider block takes your Claude Enterprise organization’s ID in `organization_id`. While that organization is active in claude.ai, the [Account settings](https://claude.ai/settings/account) page (**Settings > Account**) shows it as **Organization ID**.

The provider needs an [Enterprise Admin API key](https://platform.claude.com/docs/en/manage-claude/admin-api-keys#create-a-key-for-a-claude-enterprise-organization) for that organization. The [organization pin](https://platform.claude.com/docs/en/cli-sdks-libraries/sdks/terraform/behavior#organization-pin) stops the provider if the key belongs to a different organization.

A Claude Console organization is separate from a Claude Enterprise organization. To manage both, use the provider’s [multiple identities](https://platform.claude.com/docs/en/cli-sdks-libraries/sdks/terraform/authentication#multiple-identities), with a provider block for each.
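
This minimal sketch shows one provider block per organization. It uses the provider source `anthropics/anthropic`. The variable names and the `console` alias are hypothetical. The sketch leaves out credentials, which the multiple identities page covers.

```hcl
terraform {
  required_providers {
    anthropic = {
      source = "anthropics/anthropic"
    }
  }
}

# Hypothetical variable for the Organization ID shown in Settings > Account
variable "enterprise_organization_id" {
  type = string
}

# Hypothetical variable for the Claude Console organization's ID
variable "console_organization_id" {
  type = string
}

# Default provider: the Claude Enterprise organization
provider "anthropic" {
  organization_id = var.enterprise_organization_id
  # Credentials for the Enterprise Admin API key are left out here
}

# Aliased provider (hypothetical alias): the Claude Console organization
provider "anthropic" {
  alias           = "console"
  organization_id = var.console_organization_id
  # Credentials for the Console organization are left out here
}
```

A resource uses the default provider unless it sets `provider = anthropic.console`.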

## Resources

The [Terraform Registry](https://registry.terraform.io/providers/anthropics/anthropic/latest/docs) lists each resource’s arguments and attributes. Check it for settings that are objects in the API, such as `guest_policy`, because those settings take a different form in Terraform.

The provider has these resources:

* **`anthropic_beta_claude_tag_slack_channel`:** A channel’s setup, settings, and removal
* **`anthropic_beta_claude_tag_slack_workspace`:** A Slack workspace’s settings
* **`anthropic_beta_claude_tag_bundle_target`:** A [Bundle target](https://platform.claude.com/docs/en/manage-claude/claude-tag-api/bundles#how), which attaches a Bundle to a channel or workspace

The channel resource takes Slack’s own workspace and channel IDs in `slack`. The workspace resource takes the `slws_` [Claude Tag ID](https://platform.claude.com/docs/en/manage-claude/claude-tag-api/rules-and-limits#ids) in `id`.
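
This sketch shows how the two resources take their IDs. It assumes a configured `anthropic` provider and that `slack` takes an object value. The variable and resource names are hypothetical, and the variable for `slack` is untyped because the Terraform Registry defines its keys.

```hcl
# Hypothetical: Slack's own workspace and channel IDs, keyed as the Registry describes
variable "support_slack" {
  type = any
}

# Hypothetical: the workspace's slws_ Claude Tag ID
variable "workspace_id" {
  type = string
}

resource "anthropic_beta_claude_tag_slack_channel" "support" {
  # Assumption: slack takes an object value
  slack = var.support_slack

  # Required; an apply clears most settings that you leave out
  settings = {
    enabled = true
  }
}

resource "anthropic_beta_claude_tag_slack_workspace" "main" {
  id = var.workspace_id

  # Required; an apply clears most settings that you leave out
  settings = {
    enabled = true
  }
}
```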

No resource creates a Bundle or connects a workspace. You can do both in claude.ai.

The `anthropic_workspace` resource is unrelated. It manages a Claude Platform workspace.

## Data sources

The provider has these data sources:

* **`anthropic_beta_claude_tag_slack_channel`:** One channel
* **`anthropic_beta_claude_tag_slack_channels`:** The channels that are set up in a workspace
* **`anthropic_beta_claude_tag_slack_workspace`:** One workspace
* **`anthropic_beta_claude_tag_slack_workspaces`:** Your workspaces that are set up
* **`anthropic_beta_claude_tag_bundle`:** One Bundle
* **`anthropic_beta_claude_tag_bundles`:** Your organization’s Bundles
* **`anthropic_beta_claude_tag_bundle_target`:** One Bundle target
* **`anthropic_beta_claude_tag_bundle_targets`:** A Bundle’s targets

Arguments of the data sources for one channel or workspace include:

* **`find_one_by`:** Finds the `slch_` or `slws_` ID from Slack’s own IDs, as in [Manage a workspace](https://platform.claude.com/docs/en/manage-claude/claude-tag-api/terraform#manage-a-workspace).
* **`include_inherited = true`:** Reads the settings that apply after inheritance, instead of the stored ones.
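
This sketch reads one workspace twice to compare its stored settings with the ones that apply. It assumes a configured `anthropic` provider and that the data source accepts the `slws_` ID in an `id` argument. The variable, data source, and output names are hypothetical.

```hcl
# Hypothetical: the workspace's slws_ Claude Tag ID
variable "workspace_id" {
  type = string
}

# Settings stored on the workspace itself
data "anthropic_beta_claude_tag_slack_workspace" "stored" {
  id = var.workspace_id # Assumption: the data source takes id
}

# Settings that apply after inheritance
data "anthropic_beta_claude_tag_slack_workspace" "effective" {
  id                = var.workspace_id # Assumption: the data source takes id
  include_inherited = true
}

output "enabled" {
  value = {
    stored    = data.anthropic_beta_claude_tag_slack_workspace.stored.settings.enabled
    effective = data.anthropic_beta_claude_tag_slack_workspace.effective.settings.enabled
  }
}
```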

## What Terraform clears

The channel and workspace resources require `settings`. A direct API request leaves an omitted setting unchanged, but Terraform clears each of these five settings that you leave out:

* `enabled`
* `instructions`
* `model`
* `environment_id`
* `guest_policy`

The channel or workspace then [inherits that setting](https://platform.claude.com/docs/en/manage-claude/claude-tag-api/setting-values#inheritance). You can’t recover the value that was stored. Applying `settings = {}` clears all five.

Clearing a `guest_policy` of `restrict` can let Claude answer while a Slack guest is in the channel.

A channel’s [reply mode](https://platform.claude.com/docs/en/manage-claude/claude-tag-api/setting-values#reply-mode) (`reply_mode`) keeps its value when you leave it out.
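
This sketch declares two of the five settings to show what an apply does with the rest. It assumes a configured `anthropic` provider and that `slack` takes an object value. The variable name, resource name, and instruction text are hypothetical.

```hcl
# Hypothetical: Slack's own workspace and channel IDs, keyed as the Registry describes
variable "support_slack" {
  type = any
}

resource "anthropic_beta_claude_tag_slack_channel" "support" {
  slack = var.support_slack # Assumption: slack takes an object value

  settings = {
    # Declared: the apply stores these values
    enabled      = true
    instructions = "Answer questions about open support tickets." # Hypothetical text

    # Left out and cleared, so the channel inherits them:
    #   model, environment_id, guest_policy
  }

  # reply_mode is also left out, but it keeps its stored value
}
```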

### The first apply

A workspace resource’s first apply always clears the settings that you leave out. A channel resource’s first apply clears them if the channel is [already set up](https://platform.claude.com/docs/en/manage-claude/claude-tag-api/channel-rules#set-up-and-ownership).

The plan warns that the apply clears settings, but it doesn’t list the stored values. To see and keep them, [import the channel or workspace](https://platform.claude.com/docs/en/manage-claude/claude-tag-api/terraform#import) first.
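
This sketch imports a workspace so that Terraform can write the stored values into your configuration. It assumes a configured `anthropic` provider and Terraform 1.11 or later. The import ID is the `slws_` ID. The variable, resource, and file names are hypothetical.

```hcl
# Hypothetical: the workspace's slws_ Claude Tag ID
variable "workspace_id" {
  type = string
}

# Add this instead of writing a resource block
import {
  to = anthropic_beta_claude_tag_slack_workspace.main
  id = var.workspace_id # The import ID is the slws_ ID
}
```

Run `terraform plan -generate-config-out=workspace.tf`. Terraform writes a resource block with the stored settings to `workspace.tf`. Review the generated settings, and then run `terraform apply`. You can then delete the `import` block.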

### If you leave out `enabled`

Claude is on when no [settings level](https://platform.claude.com/docs/en/manage-claude/claude-tag-api/setting-values#inheritance) sets `enabled`. The effect of leaving it out depends on the stored value:

* **Stored `false`:** Clearing it turns Claude on unless the inherited value is `false`. To keep Claude off, set `enabled = false`.
* **Stored `true`:** Clearing it turns Claude off if the inherited value is `false`.
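
This sketch models those rules without the provider. It assumes that the higher settings levels reduce to one inherited value, with `null` meaning that none of them sets `enabled`. All names are hypothetical. The stored value isn’t an input, because the apply overwrites or clears it.

```hcl
# Hypothetical: enabled as written in settings; null means you left it out
variable "declared" {
  type    = bool
  default = null
}

# Assumption: one value stands in for all higher settings levels
variable "inherited" {
  type    = bool
  default = null
}

output "claude_on_after_apply" {
  # First non-null value wins; Claude is on when no level sets enabled
  value = coalesce(var.declared, var.inherited, true)
}
```

In this model, only `declared = false` keeps Claude off for every inherited value.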

## Changes made outside Terraform

The next apply reverts changes made in claude.ai or Slack to the [five settings that Terraform clears](https://platform.claude.com/docs/en/manage-claude/claude-tag-api/terraform-rules#what-terraform-clears). It restores a setting that you declare and clears one that you leave out. You can stop such changes or keep them:

* **Stop most changes:** Ask an organization owner to turn on [Claude Tag read-only mode](https://platform.claude.com/docs/en/manage-claude/claude-tag-api/read-only-mode), which doesn’t block the provider.
* **Keep changes to a setting:** Add it to `ignore_changes` in the resource’s `lifecycle` block, as in `ignore_changes = [settings.instructions]`.

`ignore_changes` has no effect on the [first apply](https://platform.claude.com/docs/en/manage-claude/claude-tag-api/terraform-rules#first-apply), which still clears a setting that you leave out.
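
This sketch keeps edits to `instructions` made outside Terraform while Terraform still manages `enabled`. It assumes a configured `anthropic` provider. The variable name, resource name, and instruction text are hypothetical.

```hcl
# Hypothetical: the workspace's slws_ Claude Tag ID
variable "workspace_id" {
  type = string
}

resource "anthropic_beta_claude_tag_slack_workspace" "main" {
  id = var.workspace_id

  settings = {
    enabled = true

    # Declared so that the first apply stores this text instead of clearing the setting
    instructions = "Keep answers short." # Hypothetical text
  }

  lifecycle {
    # Later applies leave outside edits to instructions in place
    ignore_changes = [settings.instructions]
  }
}
```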

## Restricted runner pools

If a channel or workspace stores a [restricted runner pool](https://platform.claude.com/docs/en/manage-claude/claude-tag-api/setting-values#restricted-pools), set `environment_id` to that pool’s `ccpool_` ID. The channel or workspace data source returns it in `settings.environment_id`.

An apply that would change or clear the ID fails with [`runner_pool_restricted`](https://platform.claude.com/docs/en/manage-claude/claude-tag-api/troubleshooting#runner-pool-restricted) and stores none of that resource’s changes. That includes the first apply and an apply of `settings = {}`.

After an organization owner moves a channel or workspace onto a restricted pool, each apply fails until you set `environment_id` to that pool’s ID.
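
One way to supply the ID is to read it from the data source, as in this sketch. It assumes a configured `anthropic` provider. The data source accepts the `slws_` ID in its `id` argument. The variable, data source, and resource names are hypothetical.

```hcl
# Hypothetical: the workspace's slws_ Claude Tag ID
variable "workspace_id" {
  type = string
}

# include_inherited is left out so that this reads the stored value
data "anthropic_beta_claude_tag_slack_workspace" "stored" {
  id = var.workspace_id
}

resource "anthropic_beta_claude_tag_slack_workspace" "main" {
  id = var.workspace_id

  settings = {
    enabled = true

    # Pass the stored ccpool_ ID back so that the apply doesn't change it
    environment_id = data.anthropic_beta_claude_tag_slack_workspace.stored.settings.environment_id
  }
}
```

This approach follows whatever value is stored, so Terraform no longer reverts outside changes to `environment_id`. To pin one pool, write its `ccpool_` ID in the configuration instead.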

## Restricted compliance configurations

A [restricted compliance configuration](https://platform.claude.com/docs/en/manage-claude/claude-tag-api/troubleshooting#compliance-configuration-restricted), such as zero data retention, limits what an apply can do:

* **Setting up a channel, attaching a Bundle, or changing a setting:** The API refuses the request.
* **Removing a channel:** The API removes it even while Claude is on. Don’t change `enabled` first, because the API refuses that setting change.

## What destroying a resource does

| Resource | Result |
| ----- | ----- |
| Channel | [Removes the channel from Claude Tag](https://platform.claude.com/docs/en/manage-claude/claude-tag-api/remove-a-channel), including its sessions and memory, which you can’t undo |
| Workspace | Stops managing the workspace, which keeps its settings |
| Bundle target | Detaches the Bundle |

To clear a workspace’s settings, apply `settings = {}` before you destroy the resource. That apply [can turn Claude on or off](https://platform.claude.com/docs/en/manage-claude/claude-tag-api/terraform-rules#cleared-enabled) across the workspace, and it fails on a [restricted pool](https://platform.claude.com/docs/en/manage-claude/claude-tag-api/terraform-rules#restricted-pools).
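
This sketch is the configuration to apply before you delete the resource block. It assumes a configured `anthropic` provider, and the variable and resource names are hypothetical.

```hcl
# Hypothetical: the workspace's slws_ Claude Tag ID
variable "workspace_id" {
  type = string
}

resource "anthropic_beta_claude_tag_slack_workspace" "main" {
  id = var.workspace_id

  # Clears enabled, instructions, model, environment_id, and guest_policy
  settings = {}
}
```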

To stop managing a channel or a Bundle target without removing or detaching it, use a `removed` block, as in [Stop managing a channel](https://platform.claude.com/docs/en/manage-claude/claude-tag-api/terraform#stop-managing). You can instead run `terraform state rm` before you delete the resource block.
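
This sketch takes the place of a channel’s resource block. It assumes Terraform 1.7 or later, and the resource name `support` is hypothetical.

```hcl
removed {
  # Hypothetical address of the resource block that you deleted
  from = anthropic_beta_claude_tag_slack_channel.support

  lifecycle {
    # Drop the resource from state without removing the channel
    destroy = false
  }
}
```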

### Deletion protection

These actions destroy the channel resource:

* Running `terraform destroy`
* Deleting the resource block
* Changing the `slack` argument

While the channel resource’s `deletion_protection` argument is `true`, the plan for each of these actions fails. Protection follows these rules:

* It’s on by default, including for an imported channel.
* One apply can’t both turn it off and remove the channel, because the provider reads the argument from state, not from your configuration.
* It doesn’t stop a `removed` block or `terraform state rm`.

The provider’s [deletion protection](https://platform.claude.com/docs/en/cli-sdks-libraries/sdks/terraform/behavior#deletion-protection) rules say what else it covers.
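
Removing a protected channel therefore takes two applies. This sketch shows the first one. It assumes a configured `anthropic` provider and that `slack` takes an object value. The variable and resource names are hypothetical.

```hcl
# Hypothetical: Slack's own workspace and channel IDs, keyed as the Registry describes
variable "support_slack" {
  type = any
}

resource "anthropic_beta_claude_tag_slack_channel" "support" {
  slack = var.support_slack # Assumption: slack takes an object value

  # This apply writes false to state, where the provider reads it
  deletion_protection = false

  settings = {
    # Needed if Claude is on; leave unchanged under a restricted compliance configuration
    enabled = false
  }
}
```

For the second apply, delete the resource block.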

### When the API refuses a removal

The fix depends on the cause:

* **Claude is on in the channel:** The error code is [`slack_channel_enabled`](https://platform.claude.com/docs/en/manage-claude/claude-tag-api/troubleshooting#slack-channel-enabled). Apply `enabled = false` first. To check whether Claude is on, read `settings.enabled` from the channel’s data source with `include_inherited = true`.
* **The channel has a [setting that stops the API from removing it](https://platform.claude.com/docs/en/manage-claude/claude-tag-api/channel-rules#cannot-remove):** The error is a `400` with no code, and turning Claude off doesn’t help. [Stop managing the channel](https://platform.claude.com/docs/en/manage-claude/claude-tag-api/terraform#stop-managing) and ask an organization owner to remove it in claude.ai.

### Channel replacement

Changing the `slack` argument replaces the resource, which affects both channels:

* **Old channel:** The apply [removes the channel from Claude Tag](https://platform.claude.com/docs/en/manage-claude/claude-tag-api/remove-a-channel), which you can’t undo. Before you apply, check the channel in claude.ai for configuration that Terraform doesn’t show, such as its list of plugins. The new channel doesn’t get that configuration, or the old channel’s sessions or memory, so also [export any transcripts](https://platform.claude.com/docs/en/manage-claude/compliance-sessions#retrieve-remote-sessions) that you must keep. Transcripts name the channel by its [agent ID](https://platform.claude.com/docs/en/manage-claude/claude-tag-api/activity-feed-events#ids).
* **New channel:** If it’s already set up, the apply clears settings as any [first apply](https://platform.claude.com/docs/en/manage-claude/claude-tag-api/terraform-rules#first-apply) does.

A replacement takes three applies. If the first apply sets `enabled = false`, Claude is off in the new channel between the second and third applies. Make these changes in order:

| Apply | Change to the resource block |
| ----- | ----- |
| First | `deletion_protection = false`, plus `enabled = false` if Claude is on in the old channel |
| Second | The new channel’s IDs in `slack` |
| Third | `deletion_protection = true` and the `enabled` value that the new channel needs |
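
This sketch drives the three applies from one hypothetical `step` variable. It assumes a configured `anthropic` provider, that `slack` takes an object value, that Claude is on in the old channel, and that Claude should end up on in the new one. All variable and resource names are hypothetical.

```hcl
# Hypothetical: which of the three applies this is
variable "step" {
  type = number

  validation {
    condition     = contains([1, 2, 3], var.step)
    error_message = "The step value must be 1, 2, or 3."
  }
}

# Hypothetical: Slack's own IDs for each channel, keyed as the Registry describes
variable "old_slack" {
  type = any
}

variable "new_slack" {
  type = any
}

resource "anthropic_beta_claude_tag_slack_channel" "support" {
  # The second apply switches channels, which replaces the resource
  slack = var.step >= 2 ? var.new_slack : var.old_slack

  # Off for the first two applies, back on for the third
  deletion_protection = var.step == 3

  settings = {
    # Assumption: Claude should be on in the new channel after the third apply
    enabled = var.step == 3
  }
}
```

Run `terraform apply -var step=1`, then repeat with `step=2` and `step=3`. Add any of `instructions`, `model`, `environment_id`, and `guest_policy` that you want to keep, because each apply clears the ones that you leave out.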
